---
name: ai-tool-handoff
description: >
  Detects when Luminance, Kira, or a similar bulk-review tool is in use,
  hands off the high-volume clause extraction to it, and QAs its output
  per the trust level in `~/.claude/plugins/config/claude-for-legal/corporate-legal/CLAUDE.md`.
  Use when the user says "send to Luminance", "bulk review", or "AI extraction",
  or when diligence-issue-extraction hits a high-volume category.
---

# AI Tool Handoff

## Matter context

**Matter context.** Check `## Matter workspaces` in the practice-level CLAUDE.md. If `Enabled` is `✗` (the default for in-house users), skip the rest of this paragraph — skills use practice-level context and the matter machinery is invisible. If enabled and there is no active matter, ask: "Which matter is this for? Run `/corporate-legal:matter-workspace switch <slug>` or say `practice-level`." Load the active matter's `matter.md` for matter-specific context and overrides. Write outputs to the matter folder at `~/.claude/plugins/config/claude-for-legal/corporate-legal/matters/<matter-slug>/`. Never read another matter's files unless `Cross-matter context` is `on`.
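
The routing rules above reduce to two checks: where outputs go, and which matter's files may be read. A minimal sketch, assuming `Enabled` has already been read into a boolean; `matter_folder`, `may_read`, and `NeedsMatter` are hypothetical names, not part of the plugin.

```python
from pathlib import PurePosixPath
from typing import Optional

MATTERS = PurePosixPath(
    "~/.claude/plugins/config/claude-for-legal/corporate-legal/matters"
)


class NeedsMatter(Exception):
    """Hypothetical signal: workspaces are enabled but no matter is active."""


def matter_folder(enabled: bool, active_slug: Optional[str]) -> Optional[PurePosixPath]:
    """Hypothetical helper: the output folder, or None for practice-level work."""
    if not enabled:
        return None  # matter machinery stays invisible
    if not active_slug:
        raise NeedsMatter("Which matter is this for?")  # ask, don't guess
    return MATTERS / active_slug


def may_read(active_slug: str, target_slug: str, cross_matter: str) -> bool:
    """Hypothetical helper: other matters are readable only when the flag is on."""
    return target_slug == active_slug or cross_matter == "on"
```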

---

## Purpose

Luminance and Kira are good at one thing: reading 500 contracts and finding every change-of-control (CoC) clause. They're weaker at judgment, such as deciding whether a particular CoC provision is actually triggered by this deal's structure.

This skill hands off the bulk extraction to the right tool, then runs the QA layer on what comes back.

**Before you hand off:** try `tabular-review` first (`/corporate-legal:tabular-review`). For anything the user's environment can handle — a few hundred documents, a defined column schema — native tabular review is faster to set up, has no per-document cost, and keeps the work product local. Hand off to Luminance/Kira when the corpus is genuinely too large, the team already has a license and workflow, or the matter requires a tool with a validated provenance chain.

## Load context

From `~/.claude/plugins/config/claude-for-legal/corporate-legal/CLAUDE.md`, read the AI-assisted review settings:
- Tool in use (Luminance / Kira / none)
- What it's used for (which clause types)
- Trust level (use as-is / spot-check / full re-review)
- Handoff process (who loads, who QAs)

If `~/.claude/plugins/config/claude-for-legal/corporate-legal/CLAUDE.md` says no AI tool is in use, this skill is a no-op and everything goes directly through diligence-issue-extraction.
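
One way to picture the four settings and the no-op gate is as a small record plus a routing check. This is a sketch, assuming the values have already been read out of CLAUDE.md; `ReviewConfig`, its field names, and `route` are hypothetical.

```python
from dataclasses import dataclass
from typing import Tuple


@dataclass(frozen=True)
class ReviewConfig:
    """Hypothetical shape for the AI-assisted review settings."""
    tool: str                      # "Luminance", "Kira", or "none"
    clause_types: Tuple[str, ...]  # what the tool is used for
    trust_level: str               # use as-is / spot-check / full re-review
    loader: str                    # who loads
    qa_owner: str                  # who QAs


def route(config: ReviewConfig) -> str:
    """Name the skill that should handle the category."""
    if config.tool.strip().lower() == "none":
        return "diligence-issue-extraction"  # this skill is a no-op
    return "ai-tool-handoff"
```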

## When to hand off

Hand off when all of the following hold:
- The category has more than 50 documents (at or below that, it's faster to just read them)
- The extraction target is a clause type the tool is good at (CoC, assignment, exclusivity, most-favored-nation (MFN), termination, auto-renewal)
- The documents are reasonably uniform (e.g., all customer contracts on similar paper, not a mix of contracts, letters, and board minutes)

Don't hand off:
- Bespoke or heavily negotiated documents
- Side letters and amendments (their effect depends on context, and tools miss how they interact with the main agreement)
- Anything where the question is "what does this mean for the deal" rather than "does this clause exist"
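
The two lists combine into a single test: every positive criterion must hold, and any exclusion vetoes the handoff. A minimal sketch, assuming someone has already judged uniformity and the nature of the question; `Category`, its fields, and `should_hand_off` are hypothetical names.

```python
from dataclasses import dataclass

# Clause types listed above as ones the tools handle well.
TOOL_FRIENDLY = {
    "CoC", "assignment", "exclusivity", "MFN", "termination", "auto-renewal",
}
MIN_DOCS = 50  # the category must have strictly more than this


@dataclass(frozen=True)
class Category:
    """Hypothetical summary of one diligence category."""
    doc_count: int
    target: str
    uniform: bool
    bespoke: bool = False                    # bespoke or heavily negotiated
    side_letters_or_amendments: bool = False
    asks_deal_meaning: bool = False          # "what does this mean for the deal"


def should_hand_off(c: Category) -> bool:
    # Any exclusion keeps the work in-house, whatever the volume.
    if c.bespoke or c.side_letters_or_amendments or c.asks_deal_meaning:
        return False
    return c.doc_count > MIN_DOCS and c.target in TOOL_FRIENDLY and c.uniform
```

The exclusions are checked first because volume never rescues them: 500 side letters are still side letters.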

## The handoff

### Step 1: Prepare the batch

- Identify the documents for the batch from the virtual data room (VDR) inventory
- Specify the extraction targets (which clause types) per `~/.claude/plugins/config/claude-for-legal/corporate-legal/CLAUDE.md`
- Note the materiality threshold so the tool's output can be filtered against it
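
These three items can be sketched as one pass over the inventory that also holds back the documents that shouldn't be handed off. The inventory keys (`id`, `category`, `doc_type`, `bespoke`), the helper `prepare_batch`, and a numeric threshold are assumptions for illustration; a real VDR export will look different.

```python
# Document types that stay out of the tool, per "Don't hand off".
HELD_BACK_TYPES = {"side letter", "amendment"}


def prepare_batch(inventory, category, targets, materiality_threshold):
    """Hypothetical helper: split one category into tool batch vs. manual read."""
    batch, manual = [], []
    for doc in inventory:  # assumed keys: id, category, doc_type, bespoke
        if doc["category"] != category:
            continue
        held_back = doc["doc_type"] in HELD_BACK_TYPES or doc.get("bespoke", False)
        (manual if held_back else batch).append(doc["id"])
    return {
        "batch": batch,
        "manual": manual,
        "targets": list(targets),
        # Recorded for filtering the output later; it does not filter the input.
        "materiality_threshold": materiality_threshold,
    }
```

Keeping the `manual` list alongside the batch means held-back documents stay visible instead of silently dropping out of the category.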

### Step 2: Load (or instruct the loader)

Check `~/.claude/plugins/config/claude-for-legal/corporate-legal/CLAUDE.md` for who loads. If it's you, generate the load instructions. If it's someone else, generate the request:

```markdown
## [Tool] Load Request — [Deal code] — [Category]

**Documents:** [N] docs from VDR folder [path]
**Load to:** [Tool workspace/matter]
**Extraction targets:**
- Change of control / assignment
- Exclusivity
- [etc. per `~/.claude/plugins/config/claude-for-legal/corporate-legal/CLAUDE.md`]

**Filter output:** Flag only where extraction target is present — no need for "no CoC clause found" for every doc.

**Return by:** [date]
```

### Step 3: QA the output

When the tool returns results, apply the trust level:

**"Use as-is":** Ingest directly into diligence findings. (Only if `~/.claude/plugins/config/claude-for-legal/corporate-legal/CLAUDE.md` sets this trust level, which is rare.)

**"Spot-check X%":** Randomly sample X% of flagged documents. For each, read the actual clause and compare to the tool's extraction. If error rate is low, accept the batch. If errors found, widen the sample.

**"Full human review of flagged":** The tool narrows the universe (500 docs → 80 with CoC clauses), and a human reads all 80. The tool saves the time of reading the 420 it didn't flag.
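
The spot-check branch is the one with mechanics worth pinning down. A minimal sketch, with a numeric cutoff for "low" (`max_error_rate`, which this skill doesn't define and the team would have to set); `draw_sample` and `qa_decision` are hypothetical names.

```python
import math
import random


def draw_sample(flagged_ids, pct, seed, already_checked=()):
    """Randomly pick pct% of flagged docs, skipping any already checked."""
    flagged = set(flagged_ids)
    pool = sorted(flagged - set(already_checked))  # sorted so the seed is repeatable
    size = min(len(pool), math.ceil(len(flagged) * pct / 100))  # round up
    return random.Random(seed).sample(pool, size)


def qa_decision(errors, checked, max_error_rate):
    """Map the observed error rate to a QA outcome. The team sets the cutoff."""
    if checked == 0:
        raise ValueError("no documents were checked")
    if errors / checked <= max_error_rate:
        return "Accepted"
    return "Widened sample"


flagged = [f"DOC-{i:03d}" for i in range(80)]  # hypothetical document IDs
first = draw_sample(flagged, pct=10, seed=1)
wider = draw_sample(flagged, pct=10, seed=2, already_checked=first)
```

Recording the seed lets someone else reproduce the sample. Small samples are weak evidence: if 8 of 80 flagged extractions are wrong, a random sample of 8 still comes back clean roughly 40% of the time. Sampling only flagged documents also tests what the tool extracted, not what it missed.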

### Step 4: Judgment layer

The tool found the clauses. Now apply judgment.

For each flagged CoC provision, ask whether this deal actually triggers it:
- Is the deal a stock sale, an asset sale, or a merger? Each can trip different triggers.
- How does the contract define "change of control": majority ownership, board control, or something else?
- Is there a carve-out for this type of transaction?

This is the part the tool can't do. Output goes to diligence findings in house format.
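
Code can't answer these questions, but it can record the reviewer's answers consistently and keep unanswered ones from being counted either way. A sketch, assuming each answer comes from a person reading the clause; `CocReview`, its fields, and the three outcome labels are hypothetical.

```python
from dataclasses import dataclass
from typing import FrozenSet, Optional


@dataclass(frozen=True)
class CocReview:
    """Hypothetical record of a reviewer's answers for one flagged provision."""
    doc_id: str
    covered_structures: FrozenSet[str]  # deal structures the clause reaches
    definition_met: Optional[bool]      # None means not yet answered
    carve_out_applies: Optional[bool]   # None means not yet answered


def classify(review: CocReview, deal_structure: str) -> str:
    # Any one of these answers is enough to rule the provision out.
    if (deal_structure not in review.covered_structures
            or review.definition_met is False
            or review.carve_out_applies is True):
        return "not triggered"
    # An unanswered question must not be counted as triggered.
    if review.definition_met is None or review.carve_out_applies is None:
        return "open question"
    return "triggered"
```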

## Output

> The QA summary below is derived from VDR documents that are privileged, confidential, or both. It inherits the sources' privilege and confidentiality status — distribution beyond the privilege circle can waive privilege. Store with the matter's privileged files.

```markdown
## AI Tool Handoff Summary — [Category]

**Tool:** [Luminance / Kira]
**Documents processed:** [N]
**Extraction targets:** [clause types]

### QA

**Trust level:** [per `~/.claude/plugins/config/claude-for-legal/corporate-legal/CLAUDE.md`]
**Sample size:** [N] docs spot-checked
**Error rate:** [X]% — [Accepted / Widened sample / Full re-review triggered]

### Results

| Clause type | Docs flagged | After judgment layer | Material |
|---|---|---|---|
| Change of control | [N] | [N actually triggered by deal structure] | [N above threshold] |
| Assignment | [N] | [N] | [N] |

**→ [N] findings added to diligence issues**
**→ [N] consents added to closing checklist**
```
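
The Results table is a funnel: flagged, then triggered, then material. A minimal sketch of the tally, assuming one record per document per clause type and a materiality threshold expressed as a contract value; `Flag`, its fields, and `results_rows` are hypothetical.

```python
from dataclasses import dataclass


@dataclass(frozen=True)
class Flag:
    """Hypothetical record: one flagged clause type in one document."""
    clause_type: str
    triggered: bool        # outcome of the judgment layer
    contract_value: float  # assumption: materiality is measured by value


def results_rows(flags, threshold):
    """Return one markdown table row per clause type, in first-seen order."""
    counts = {}
    for f in flags:
        row = counts.setdefault(f.clause_type, [0, 0, 0])
        row[0] += 1                            # Docs flagged
        if f.triggered:
            row[1] += 1                        # After judgment layer
            if f.contract_value > threshold:
                row[2] += 1                    # Material
    return [f"| {name} | {a} | {b} | {c} |" for name, (a, b, c) in counts.items()]
```

Nesting the checks keeps each column a subset of the one to its left, so a large contract whose clause isn't triggered is not counted as material.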

## Close with the next-steps decision tree

End with the next-steps decision tree per CLAUDE.md `## Outputs`. Customize the options to what this skill just produced — the five default branches (draft the X, escalate, get more facts, watch and wait, something else) are a starting point, not a lock-in. The tree is the output; the lawyer picks.

## What this skill does not do

- It doesn't run Luminance or Kira; it manages the handoff and QA. A human (or the tool's own interface) runs the extraction.
- It doesn't redo the tool's work from scratch. If `~/.claude/plugins/config/claude-for-legal/corporate-legal/CLAUDE.md` says spot-check 10%, check 10%, not 100%, unless errors in the sample call for widening it.
- It doesn't decide the trust level. That's in `~/.claude/plugins/config/claude-for-legal/corporate-legal/CLAUDE.md`, set at cold-start based on the team's experience with the tool.
