---
name: board-minutes
description: >
  Drafts board or committee meeting minutes in your house format. Auto-detects
  upcoming board and committee meetings from your calendar, asks for the agenda
  and any slides or pre-read materials, and produces a complete draft in the
  format learned from your seed minutes. Also handles written consents in lieu
  of meetings. Trigger: "board minutes", "draft minutes", "upcoming board
  meeting", "committee minutes", "written consent", or calendar detection of
  an upcoming board or committee event.
---

# Board Minutes

## Matter context

**Matter context.** Check `## Matter workspaces` in the practice-level CLAUDE.md. If `Enabled` is `✗` (the default for in-house users), skip the rest of this paragraph — skills use practice-level context and the matter machinery is invisible. If enabled and there is no active matter, ask: "Which matter is this for? Run `/corporate-legal:matter-workspace switch <slug>` or say `practice-level`." Load the active matter's `matter.md` for matter-specific context and overrides. Write outputs to the matter folder at `~/.claude/plugins/config/claude-for-legal/corporate-legal/matters/<matter-slug>/`. Never read another matter's files unless `Cross-matter context` is `on`.
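
The matter routing rules can be sketched as two small checks. This is a minimal illustration: the matters path comes from the paragraph above, while `resolve_scope`, `may_read`, and their return values are hypothetical names, not part of the plugin.

```python
from pathlib import Path

# Output root named in the matter-context rules.
MATTERS_ROOT = Path("~/.claude/plugins/config/claude-for-legal/corporate-legal/matters")


def resolve_scope(enabled, active_matter):
    """Hypothetical helper: return (scope, output folder or None)."""
    if not enabled:
        # Matter workspaces are off: use practice-level context only.
        return "practice-level", None
    if active_matter is None:
        # Enabled, but no matter selected: ask the user before going further.
        return "ask-user", None
    if active_matter == "practice-level":
        return "practice-level", None
    return "matter", MATTERS_ROOT / active_matter


def may_read(active_matter, target_matter, cross_matter_on):
    """Hypothetical helper: another matter's files need cross-matter context on."""
    return target_matter == active_matter or cross_matter_on
```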

---

## Purpose

Board minutes are a legal record. They need to be accurate, complete, and in a format that will hold up under scrutiny — whether that's a financing due diligence review, a regulatory inquiry, or an M&A data room. This skill drafts them in your house format so you spend your time reviewing and correcting, not formatting and re-typing.

## Load context

- `~/.claude/plugins/config/claude-for-legal/corporate-legal/CLAUDE.md` → `## Board & Secretary` section:
  - Minutes format (long-form narrative / action minutes / hybrid)
  - Minutes template extracted from seed documents (structure, resolution language, header format)
  - Board composition and committees
  - Written consents — what they're used for and any limits
- If `~/.claude/plugins/config/claude-for-legal/corporate-legal/CLAUDE.md` has no minutes format: run cold-start first. Do not proceed with a generic format.
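
One way to express the "no format, no draft" check is sketched here. The `## Board & Secretary` section of CLAUDE.md records the format under `**Minutes template:**` on a single line such as `- Structure: hybrid`; the helper names `section` and `minutes_format` are the example's own.

```python
import re

FORMATS = ("long-form narrative", "action minutes", "hybrid")


def section(markdown, title):
    """Hypothetical helper: return the body of a level-2 section, or ''."""
    pattern = rf"^## {re.escape(title)}[ \t]*\n(.*?)(?=^## |\Z)"
    match = re.search(pattern, markdown, re.MULTILINE | re.DOTALL)
    return match.group(1) if match else ""


def minutes_format(claude_md):
    """Hypothetical helper: return the house format, or None if cold-start is needed."""
    body = section(claude_md, "Board & Secretary")
    # The value sits on the same line as the "Structure" label.
    match = re.search(r"^- Structure:[ \t]*(.*)", body, re.IGNORECASE | re.MULTILINE)
    if not match:
        return None
    value = match.group(1).lower()
    found = [name for name in FORMATS if name in value]
    # Zero matches (blank) or several (an unfilled option list) count as unset.
    return found[0] if len(found) == 1 else None
```

A `None` result means stop and run cold-start rather than fall back to a generic format.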

---

## Step 1: Identify the meeting

### Calendar detection

If the calendar connector is authorized, search for upcoming events matching board and committee keywords:

**Search terms:** "Board of Directors", "Board Meeting", "Audit Committee", "Compensation Committee", "Comp Committee", "Nominating", "Nom/Gov", "Governance Committee", "Special Committee", "Board of Directors — [Company]"

**Time window:** Look 30 days forward. If no upcoming meeting is found, look 14 days back (minutes are often drafted after the fact).
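
The keyword match and the forward-then-backward window can be sketched as follows. The sketch assumes the connector's events have already been reduced to dicts with `title` and `date` keys; that shape and the name `find_meetings` are hypothetical, not the connector's API.

```python
from datetime import date, timedelta

# Search terms in lowercase. Substring matching means "board of directors"
# also covers titles that append the company name.
KEYWORDS = (
    "board of directors", "board meeting", "audit committee",
    "compensation committee", "comp committee", "nominating", "nom/gov",
    "governance committee", "special committee",
)


def find_meetings(events, today):
    """Hypothetical helper. Assumes each event is {"title": str, "date": date}."""
    matches = [e for e in events if any(k in e["title"].lower() for k in KEYWORDS)]

    # First pass: today through 30 days forward, soonest first.
    upcoming = [e for e in matches if today <= e["date"] <= today + timedelta(days=30)]
    if upcoming:
        return sorted(upcoming, key=lambda e: e["date"])

    # Fallback: the previous 14 days, most recent first.
    recent = [e for e in matches if today - timedelta(days=14) <= e["date"] < today]
    return sorted(recent, key=lambda e: e["date"], reverse=True)
```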

Present what you find:

> I found the following board or committee meetings on your calendar:
>
> 1. **[Meeting name]** — [Date], [Time], [Location/Virtual]
> 2. **[Meeting name]** — [Date], [Time], [Location/Virtual]
>
> Which one are these minutes for? Or is it a different meeting not on here?

If the calendar connector is not authorized or returns nothing: ask directly — what meeting, what date, what type (full board / which committee)?

### Meeting metadata to confirm

Once the meeting is identified, confirm or fill in:

- **Meeting type:** Full Board of Directors / [Committee name]
- **Date and time**
- **Location or platform** (in-person address / Zoom / Teams / telephonic)
- **Called by / Notice:** Who called the meeting, and was proper notice given? (Yes / waived; a waiver of notice is a common exhibit)

---

## Step 2: Attendance

Ask for the attendee list, or offer to pull from the calendar invite if the connector is authorized.

**Directors present:**
- Pull from board composition in `~/.claude/plugins/config/claude-for-legal/corporate-legal/CLAUDE.md` as the starting point
- Ask who was actually present, who was absent, and whether any absent directors had advance notice

**Management present:**
- Who from management attended? (CFO, CAO, CTO, etc.)
- Note: management attendees are typically listed separately from directors

**Guests:**
- Outside counsel present? (Name and firm)
- Investment bankers, auditors, or other advisors?
- Any guests who attended for specific agenda items only (note their attendance as limited to that item)

**Chair:**
- Who chaired the meeting?
- Who acted as secretary?

**Quorum:**

- Check the charter and bylaws for the quorum requirement. If the charter is silent, research the applicable state corporate law for the default rule for this entity type. Record what you confirmed (source and pinpoint) in the drafting notes.
- Confirm quorum was present. If not: stop and flag before drafting. Do not produce minutes that imply a valid meeting occurred. Surface the question to outside counsel — the remediation path (ratification, re-meeting, written consent, other) depends on the state of incorporation and the nature of the action.
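
The attendance and quorum steps can be sketched together. The sketch deliberately takes the required headcount as an input, since that number comes from the charter, bylaws, or state law as confirmed above; `confirm_quorum` and `QuorumNotMet` are hypothetical names.

```python
class QuorumNotMet(Exception):
    """Hypothetical signal: stop drafting and flag for outside counsel."""


def confirm_quorum(roster, attendees, required):
    """Hypothetical helper.

    roster: directors (or committee members) from the board composition.
    attendees: everyone who attended, including management and guests.
    required: headcount confirmed from the governing documents, not computed here.
    """
    # Only people on the roster count; management and guests are ignored.
    present = [name for name in roster if name in attendees]
    absent = [name for name in roster if name not in attendees]
    if len(present) < required:
        raise QuorumNotMet(f"{len(present)} present, {required} required")
    return {
        "present": present,
        "absent": absent,
        "statement": f"{len(present)} of {len(roster)} directors present",
    }
```

Raising instead of returning a flag mirrors the rule that no minutes are produced when quorum fails.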

---

## Step 3: Materials

Ask for the meeting materials. These are the source for the agenda items and any resolutions.

> Can you share the agenda and any pre-read materials for this meeting? Even a rough agenda is enough to structure the minutes. If there were board slides or a management presentation, upload those too — I'll use them to fill in the agenda item summaries.
>
> If materials weren't distributed in advance, tell me the agenda items and I'll draft placeholders for each.

**From the agenda and slides, extract:**
- Agenda items in order
- Any resolutions proposed (look for board approval language: "approve," "authorize," "ratify," "adopt," "elect")
- Any exhibits referenced (management presentations, financial reports, legal memos, valuations)
- Any votes expected
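
A rough first pass at spotting proposed resolutions is a keyword scan over the agenda items. This sketch assumes the agenda is already a list of strings; the inflected and noun forms (such as "approval" or "election") and the name `likely_resolutions` are additions for illustration.

```python
import re

# The five approval verbs plus common inflections (the inflections are an assumption).
# Word boundaries keep "electronic" from matching "elect".
APPROVAL = re.compile(
    r"\b(?:approv(?:e|es|ed|ing|al)"
    r"|authoriz(?:e|es|ed|ing|ation)"
    r"|ratif(?:y|ies|ied|ying|ication)"
    r"|adopt(?:s|ed|ing|ion)?"
    r"|elect(?:s|ed|ing|ion)?)\b",
    re.IGNORECASE,
)


def likely_resolutions(agenda_items):
    """Hypothetical helper: return (item number, text) pairs, in agenda order."""
    return [
        (number, item)
        for number, item in enumerate(agenda_items, start=1)
        if APPROVAL.search(item)
    ]
```

A match only suggests that a resolution may be needed; the wording actually adopted still has to be confirmed.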

**If no materials:** Ask the user to list the agenda items, then proceed with placeholders for discussion content.

---

## Step 4: Draft the minutes

Use the house format from `~/.claude/plugins/config/claude-for-legal/corporate-legal/CLAUDE.md`. Do not default to a generic format. The seed minutes are the template: replicate their structure, header, resolution language, and level of discussion detail.

### Standard structure (adapt to house format)

**Header block:**
```
MINUTES OF [MEETING TYPE] OF THE BOARD OF DIRECTORS
[OR: MINUTES OF THE [COMMITTEE NAME] OF THE BOARD OF DIRECTORS]
OF [COMPANY NAME]

[Date]
[Location / Telephonic / Video Conference]
```

**Opening:**
- Meeting called to order by [Chair name] at [time]
- Notice: [proper notice given / notice waived — attach waiver as exhibit if applicable]
- Quorum confirmed: [N of M directors present]
- Secretary: [name]

**Attendees:**
- Directors present: [list]
- Directors absent: [list, if any]
- Also present: [management, outside counsel, guests — with roles]

**Previous minutes:**
Standard language: approval of the minutes of the prior meeting. Pull the prior meeting date from the board calendar in `~/.claude/plugins/config/claude-for-legal/corporate-legal/CLAUDE.md` if available; otherwise leave it as [DATE OF PRIOR MEETING].

**Agenda items — one section per item:**

```
[AGENDA ITEM TITLE]

[Chair/presenter name] [presented / reported on / led a discussion of] [topic].

[Discussion summary — see drafting notes below]

[If resolution follows:]
Upon motion duly made and seconded, the following resolution was adopted [by unanimous vote / by a vote of N for, N against, N abstaining]:

RESOLVED, that [resolution text in house language from `~/.claude/plugins/config/claude-for-legal/corporate-legal/CLAUDE.md`].
```
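
Choosing between the two vote phrasings in this template can be sketched as a small function. It assumes that any abstention rules out "unanimous" and that the tally should equal the directors present minus any recusals; both assumptions, and the name `vote_phrase`, are illustrative and yield to house practice.

```python
def vote_phrase(in_favor, against, abstaining, present, recused=0):
    """Hypothetical helper: return the vote wording for the resolution line."""
    # Assumption: every director present and not recused appears in the tally.
    if in_favor + against + abstaining != present - recused:
        raise ValueError("Vote tally does not match attendance; flag for review")
    # Assumption: a single abstention means the vote is not described as unanimous.
    if in_favor > 0 and against == 0 and abstaining == 0:
        return "by unanimous vote"
    return f"by a vote of {in_favor} for, {against} against, {abstaining} abstaining"
```

The function only formats the count. Whether the vote was enough to carry the resolution is the attorney's call.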

**Adjournment:**
Standard language: meeting adjourned at [time], there being no further business.

**Signature block:**
Secretary signature line. Some formats include a chair countersignature.

---

### Drafting notes

**Discussion summaries:** The hardest part of minutes is deciding how much discussion to capture. Follow the house format from seed documents exactly:

- *Long-form narrative:* Summarize the substance of the discussion: what questions were raised, what information was presented, and what factors the board considered. Do not quote individuals unless the specific attribution matters legally.
- *Action minutes:* Note only what was presented and what action was taken. No discussion content beyond "the board discussed the matter."
- *Hybrid:* Full narrative for major items (acquisitions, financials, significant approvals), action-only for routine items.

When materials were provided: pull summary content from the slides and management presentation. State that the board "received and reviewed" the presentation, then summarize what it covered.

When no materials: insert `[PLACEHOLDER — summarize discussion here]` and flag it clearly. Do not fabricate discussion content.
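
The format and placeholder rules combine into one decision per agenda item. This minimal sketch assumes a summary drawn from the materials is passed in (or `None` when there are no materials) and that someone has already judged whether the item is major; `discussion_text` and its parameters are hypothetical.

```python
# The placeholder marker from the drafting notes (\u2014 is its dash character).
PLACEHOLDER = "[PLACEHOLDER \u2014 summarize discussion here]"
ACTION_ONLY = "The board discussed the matter."


def discussion_text(house_format, is_major, summary):
    """Hypothetical helper: pick the discussion paragraph for one agenda item."""
    if house_format not in ("long-form narrative", "action minutes", "hybrid"):
        raise ValueError("No house format on file; run cold-start first")
    if summary is None:
        # No materials: never invent content, whatever the format.
        return PLACEHOLDER
    narrative = house_format == "long-form narrative" or (
        house_format == "hybrid" and is_major
    )
    return summary if narrative else ACTION_ONLY
```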

**Resolutions:** Use the exact resolution language from the seed minutes — "RESOLVED, THAT" vs. "BE IT RESOLVED" vs. "RESOLVED" alone. The language is house style, not interchangeable.

**Exhibit references:** Letter exhibits in the order they first appear (Exhibit A, B, C). Common exhibits: management presentation, financial statements, valuation reports, legal opinions, waivers of notice, consents.
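
Exhibit labeling can be sketched as a single pass over the references in the draft. The sketch assumes a document cited twice keeps its first label and that labels continue AA, AB after Z; both conventions and the helper names are assumptions, and the seed minutes control if they differ.

```python
def exhibit_letter(index):
    """Hypothetical helper: 0 -> A, 25 -> Z, 26 -> AA (rollover is an assumption)."""
    label = ""
    index += 1
    while index:
        index, remainder = divmod(index - 1, 26)
        label = chr(ord("A") + remainder) + label
    return label


def label_exhibits(references):
    """Hypothetical helper: map each document to a label by first appearance."""
    labels = {}
    for document in references:
        # Repeat references reuse the label already assigned.
        if document not in labels:
            labels[document] = f"Exhibit {exhibit_letter(len(labels))}"
    return labels
```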

---

## Step 4.5: Consequential-action gate (adopt minutes)

**Before adopting minutes as final:** Read `## Who's using this` in `~/.claude/plugins/config/claude-for-legal/corporate-legal/CLAUDE.md`. If the Role is **Non-lawyer**, show this prompt and wait for an answer:

> Adopting minutes makes them the official record of what the board decided — they're the primary evidence of authorization for the actions taken at the meeting. Have you reviewed this with an attorney? If yes, proceed. If no, here's a brief to bring to them:
>
> - What was decided (resolutions, votes, who was present)
> - What the draft captures and what is still a placeholder
> - Open questions (any flagged attendance, quorum, or conflict notes)
> - What could go wrong (misstated resolutions, missing disclosures, quorum defects, privilege leakage in discussion summaries)
> - What to ask the attorney (is the discussion depth right for this board's practice; are exec-session notes properly segregated; do any items need more documentation)
>
> If you need to find an attorney, solicitor, barrister, or other authorised legal professional: contact your professional regulator (state bar in the US, SRA/Bar Standards Board in England & Wales, Law Society in Scotland/NI/Ireland/Canada/Australia, or your jurisdiction's equivalent) for a referral service.

Do not produce the final adoption-ready version past this gate without an explicit yes. A marked-DRAFT for attorney review is fine.
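
The gate amounts to a default-deny check. This sketch assumes the role is the string read from `## Who's using this` and treats only a literal "yes" as explicit; the name `permitted_output` and its return values are hypothetical.

```python
def permitted_output(role, answer=None):
    """Hypothetical helper: return the version the skill may produce."""
    if role.strip().lower() != "non-lawyer":
        # The gate applies only to non-lawyers.
        return "adoption-ready"
    # Assumption: silence or a hedged reply is not an explicit yes.
    confirmed = answer is not None and answer.strip().lower() == "yes"
    return "adoption-ready" if confirmed else "marked-DRAFT"
```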

---

## Step 5: Output and review prompts

Produce the full draft. The minutes themselves are a corporate record, not privileged; do not apply the work-product header to the minutes as circulated. The drafting notes, placeholder flags, and review checklist below are work product — prepend the work-product header from `~/.claude/plugins/config/claude-for-legal/corporate-legal/CLAUDE.md` `## Outputs` (it differs by user role — see `## Who's using this`):

```
[WORK-PRODUCT HEADER — per plugin config ## Outputs — differs by role; see `## Who's using this`]
```

After the draft, add a review checklist:

```
[WORK-PRODUCT HEADER — per plugin config ## Outputs — differs by role; see `## Who's using this`]

REVIEW CHECKLIST — please verify before circulating:

□ All directors confirmed present/absent (check against actual attendance)
□ Quorum confirmed correct
□ Resolution language matches what was actually approved (check wording carefully)
□ Votes recorded correctly — any abstentions or dissents to note?
□ Exhibits numbered and referenced correctly
□ Any executive sessions held? (Add separate executive session note if so)
□ Any conflicts of interest disclosed? (Director recusal to note if applicable)
□ Time of adjournment to fill in
□ Outside counsel reviewed? (If required by your process)
```

Flag any sections where content is a placeholder and needs the attorney's input before the minutes are accurate.
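
Because the templates mark unfilled fields with square brackets, a simple scan can list what is still open. This sketch assumes the draft is plain text and that every bracketed span is a candidate placeholder; `open_placeholders` is a hypothetical name.

```python
import re

# Assumption: any single-line [bracketed] span may be an unfilled field.
BRACKETED = re.compile(r"\[[^\[\]\n]+\]")


def open_placeholders(draft):
    """Hypothetical helper: return (line number, placeholder) pairs for review."""
    return [
        (line_number, match.group())
        for line_number, line in enumerate(draft.splitlines(), start=1)
        for match in BRACKETED.finditer(line)
    ]
```

The scan errs toward over-flagging (it also catches intentional brackets such as "[sic]"), which seems the safer direction for a legal record.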

Add as a final pre-adoption note on the draft, stripped before adoption:

> This is a draft for attorney review, not adopted minutes. Adopted minutes are the official record of board action and carry legal consequences — a licensed attorney reviews, edits, and takes professional responsibility before adoption. Do not adopt this draft unreviewed.

---

## Written consents

For drafting written consents in lieu of a meeting, use `/corporate-legal:written-consent`. That skill handles precedent search, state-law confirmation, and the scope warning for major one-off actions.

---

## What this skill does not do

- It does not attend the meeting or capture real-time discussion — it drafts from materials and attorney input.
- It does not determine whether a resolution is legally valid or sufficient — it drafts in house format; legal judgment on adequacy is the attorney's call.
- It does not finalize minutes — the draft requires attorney review before circulation.
- It does not distribute minutes — output is for the attorney to review, edit, and circulate via their own process.
