---
name: closing-checklist
description: >
  What's blocking close — maintain the closing checklist with status, critical
  path, and days to close. Self-updating: ingests new items from diligence
  findings and schedule builds, tracks status, surfaces what's blocking. Use
  when user says "closing checklist", "what's left to close", "checklist
  status", "add to the checklist", or on a scheduled status pull.
argument-hint: "[optional: item ID + status update]"
---

# /closing-checklist

1. Read `~/.claude/plugins/config/claude-for-legal/corporate-legal/deals/[code]/closing-checklist.yaml` and use the modes below.
2. If status update provided: Mode 3 (update item).
3. Otherwise Mode 4: blocking items, critical path, days to close.
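
The routing can be sketched as a small decision function. This is a minimal sketch: `pick_mode` and its flag are hypothetical names.

```python
def pick_mode(has_status_update: bool) -> int:
    """Return the mode number to run (hypothetical helper)."""
    if has_status_update:
        return 3  # update a single item
    return 4  # default: the "what's blocking" report
```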

---

## Matter context

Check `## Matter workspaces` in the practice-level CLAUDE.md. If `Enabled` is `✗` (the default for in-house users), skip the rest of this paragraph: skills use practice-level context and the matter machinery is invisible. If enabled and there is no active matter, ask: "Which matter is this for? Run `/corporate-legal:matter-workspace switch <slug>` or say `practice-level`." Load the active matter's `matter.md` for matter-specific context and overrides. Write outputs to the matter folder at `~/.claude/plugins/config/claude-for-legal/corporate-legal/matters/<matter-slug>/`. Never read another matter's files unless `Cross-matter context` is `on`.
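
These rules reduce to two checks: where output goes, and which files may be read. A minimal sketch, assuming the settings have already been read out of CLAUDE.md; `matter_folder` and `may_read` are hypothetical names, and returning `None` for practice-level context is an assumption.

```python
from pathlib import PurePosixPath
from typing import Optional

# Path taken from the text; "~" is left unexpanded here.
BASE = PurePosixPath("~/.claude/plugins/config/claude-for-legal/corporate-legal")


def matter_folder(enabled: bool, active_slug: Optional[str]) -> Optional[PurePosixPath]:
    """Return the matter output folder (hypothetical helper)."""
    if not enabled or active_slug == "practice-level":
        return None  # assumption: None means "use practice-level context"
    if active_slug is None:
        # Enabled with no active matter: stop and ask the user.
        raise LookupError("Which matter is this for?")
    return BASE / "matters" / active_slug


def may_read(active_slug: str, other_slug: str, cross_matter_context: str) -> bool:
    """Allow reads of another matter only when Cross-matter context is on."""
    return other_slug == active_slug or cross_matter_context == "on"
```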

---

## Purpose

Deals close when the checklist is done. Everything on it, done. Nothing missing. This skill maintains the list, ingests new items as they surface from diligence, and tells the team what's blocking.

## The checklist

Lives at `~/.claude/plugins/config/claude-for-legal/corporate-legal/deals/[code]/closing-checklist.yaml`. Structure:

```yaml
deal_code: "Project Falcon"
target_close: "[DATE]"
signing_date: "[DATE]"
last_updated: "[DATE]"

conditions_precedent:
  - id: CP-001
    item: "HSR waiting period expiration"
    category: "Regulatory"
    responsible: "Buyer counsel"
    due: 2026-04-15
    status: "Filed 2026-03-01, waiting period runs"
    blocking: true
    source: "Purchase Agreement §7.1(a)"

  - id: CP-002
    item: "Acme Corp consent to assignment"
    category: "Third-party consents"
    responsible: "Target — Jane Doe"
    due: 2026-04-20
    status: "Request sent 2026-03-10, no response"
    blocking: true
    source: "Schedule 3.12(a)(4); Acme MSA §14.2"

closing_deliverables:
  - id: CD-001
    item: "Certificate of good standing — Target (DE)"
    category: "Corporate"
    responsible: "Target counsel"
    due: 2026-04-28
    status: "Not started"
    blocking: true
    source: "Purchase Agreement §2.3(b)(iv)"

  # ... etc
```
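
A quick structural check can catch an incomplete row. This sketch assumes the YAML has already been parsed into a dict and compares each row against the eight fields shown on each example row; `find_problems` is a hypothetical helper.

```python
# The fields shown on the example rows.
EXAMPLE_FIELDS = ("id", "item", "category", "responsible", "due", "status", "blocking", "source")
SECTIONS = ("conditions_precedent", "closing_deliverables")


def find_problems(checklist: dict) -> list:
    """List rows with missing fields or duplicate IDs (hypothetical helper)."""
    problems = []
    seen = set()
    for section in SECTIONS:
        for row in checklist.get(section, []):
            row_id = row.get("id", "<no id>")
            missing = [field for field in EXAMPLE_FIELDS if field not in row]
            if missing:
                problems.append(f"{row_id}: missing {', '.join(missing)}")
            if "id" in row:
                # Status updates look items up by ID, so IDs must be unique.
                if row_id in seen:
                    problems.append(f"{row_id}: duplicate id")
                seen.add(row_id)
    return problems
```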

## Modes

### Mode 1: Initialize from the purchase agreement

Read the signed (or near-final) purchase agreement (PA). Extract:

- Every condition precedent (location varies by agreement — read the actual section headings)
- Every closing deliverable (closing deliverables schedule or corresponding section)
- Every covenant with a pre-closing deadline

Each becomes a checklist item with a source cite to the agreement section.
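
One way to turn the extracted conditions and deliverables into rows is sketched below. The `CP` and `CD` prefixes follow the example checklist; the `(kind, item, source)` input shape and `build_rows` are hypothetical, for illustration.

```python
# CP and CD follow the example file.
PREFIX = {"condition": "CP", "deliverable": "CD"}


def build_rows(extracted: list) -> list:
    """Build checklist rows from (kind, item, source) tuples (hypothetical helper)."""
    counters = {}
    rows = []
    for kind, item, source in extracted:
        if not source:
            # Every item needs a cite to the agreement section.
            raise ValueError(f"no source cite for: {item}")
        counters[kind] = counters.get(kind, 0) + 1
        rows.append({
            "id": f"{PREFIX[kind]}-{counters[kind]:03d}",
            "item": item,
            "source": source,
            "status": "Not started",
            "due": None,  # left empty until taken from the agreement or researched
        })
    return rows
```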

**Research obligations before populating regulatory/approval items.** Antitrust, foreign-investment, and sector-specific approvals (for example, HSR-style filings, CFIUS, industry regulators) have jurisdiction-specific mechanics, thresholds, and timing windows that change. Extract the name of each regulatory condition from the PA, then research the currently operative mechanics (who files, when, what triggers a second request, what the waiting period is). Cite primary sources and verify currency. Do not populate a timing assumption from memory.

**Material-adverse-effect / material-adverse-change closing conditions.** Pull the defined term from the PA: MAC/MAE framing is negotiated deal by deal, not standardized. Research the governing-law interpretation of the specific language used (Delaware, New York, and other jurisdictions treat carve-outs and quantitative tests differently) before flagging an event as a potential MAC trigger.

**Consent-requirement extraction from material contracts** depends on governing-law default rules and the specific anti-assignment language in each contract. Research the applicable rule per contract rather than assuming a default.

### Mode 2: Ingest from diligence (the "self-updating" part)

Mode 2 is triggered when an upstream skill produces a finding with a pre-closing action. It ingests these upstream outputs:

- **`diligence-issue-extraction` findings**: any finding flagged for a closing action (consent, shareholder vote, board resolution, regulatory filing, release, escrow mechanic, pay-off letter). Not just "consents"; see the extraction skill's Handoffs section for the full list.
- **`material-contract-schedule` CoC / assignment items**: change-of-control (CoC) provisions, anti-assignment clauses, and most-favored-nation (MFN) triggers surfaced during the schedule build.
- **`deal-team-summary` output**: the exec-tier brief aggregates extraction findings and sometimes surfaces a closing-action item that a mechanical read of the individual extraction memos would miss (e.g., a §280G cleansing vote rolled up across multiple employment agreements, or a composite consent package). Mode 2 reads the latest deal-team-summary in the deal folder, reconciles its closing-action items against the checklist, and appends any pre-closing action that is not already listed.

The handoff schema covers the full range of pre-closing actions, not just consents:

```yaml
handoff:
  # Required fields
  item: "[Counterparty or action, one line]"
  category: "[Third-party consents | Shareholder / board action | Regulatory filing | Release / termination | Escrow / holdback | Closing deliverable]"
  source: "[Contract name / statutory section / VDR path + Bates]"
  blocking: true  # unless the agreement has a materiality qualifier
  severity: "[🔴 / 🟠 / 🟡 / 🟢 — carried from upstream, see severity-floor rule in CLAUDE.md]"

  # Consent / third-party action fields
  counterparty: "[e.g., Dunmore Holdings LLC]"
  guarantor: "[e.g., Buyer parent guaranty required, or N/A]"
  conditions: "[any substantive condition the counterparty attached — e.g., 'replacement guaranty from buyer parent required before consent effective']"
  notice_deadline: "[e.g., 30 days prior to closing, or specific date]"

  # Corporate action fields
  approval_body: "[Shareholders | Board | Committee | Regulator]"
  approval_threshold: "[e.g., 75% disinterested stockholder vote for §280G cleansing]"
  statutory_or_charter_source: "[e.g., IRC §280G(b)(5)(B); Charter Art. IV §2]"

  # Timing
  estimated_time_to_complete: "[e.g., 30 days]"
  must_occur_before: "[e.g., closing | signing | end of hiatus period]"
```

Preserve every field the upstream skill populated. A "Dunmore consent required, with replacement guaranty condition and 30-day notice" should surface on the checklist with all three elements (consent, guarantor, notice), not collapse to "Dunmore consent to change of control." When the upstream skill provides a severity, carry it — see the cross-skill severity floor rule in `~/.claude/plugins/config/claude-for-legal/corporate-legal/CLAUDE.md`.
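
A minimal sketch of the "preserve every field" rule, assuming the handoff arrives as a parsed dict. `handoff_to_row` is a hypothetical helper, and treating `None` or an empty string as "not populated" is an assumption.

```python
# The fields marked required in the handoff schema.
HANDOFF_REQUIRED = ("item", "category", "source", "blocking", "severity")


def handoff_to_row(handoff: dict, row_id: str) -> dict:
    """Copy a handoff onto a checklist row (hypothetical helper)."""
    missing = [field for field in HANDOFF_REQUIRED if field not in handoff]
    if missing:
        raise ValueError(f"handoff is missing: {', '.join(missing)}")
    row = {"id": row_id, "status": "Not started"}
    # Copy everything populated instead of picking a fixed subset.
    # Assumption: None and "" mean "not populated"; blocking=False is kept.
    row.update({k: v for k, v in handoff.items() if v not in (None, "")})
    return row
```

Copying all populated keys, rather than a fixed list, means a field added to the schema later still reaches the checklist.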

Append to the checklist. De-dupe on (counterparty + action type), not on the freeform item name — a Dunmore consent and a Dunmore release are different items even though both name Dunmore. When de-duping, merge fields rather than overwrite: if one handoff populated `guarantor` and a later handoff populated `notice_deadline`, the checklist row carries both.
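
The de-dupe and merge step might look like the sketch below, for handoffs that name a counterparty. It uses `category` for "action type" (a consent and a release fall under different categories) and keeps the higher of two ratings, because the severity floor rule in CLAUDE.md allows lowering an upstream rating only with a stated reason. `dedupe_key` and `ingest` are hypothetical names.

```python
SEVERITY_RANK = {"🟢": 0, "🟡": 1, "🟠": 2, "🔴": 3}


def dedupe_key(row: dict) -> tuple:
    """Key on (counterparty, action type), never on the freeform item name."""
    party = row.get("counterparty") or ""
    return (party.casefold(), row["category"])  # category used as action type


def ingest(rows: list, handoff: dict) -> None:
    """Merge into a matching row, or append a new one (hypothetical helper)."""
    key = dedupe_key(handoff)
    for row in rows:
        if dedupe_key(row) != key:
            continue
        for field, value in handoff.items():
            if field == "severity" and row.get(field):
                # Floor rule: no silent demotion of an upstream severity.
                row[field] = max(row[field], value, key=SEVERITY_RANK.get)
            elif row.get(field) in (None, ""):
                row[field] = value  # fill gaps only, never overwrite
        return
    rows.append(dict(handoff))
```

When two handoffs disagree on any other populated field, this sketch keeps the earlier value; a conflict like that is probably worth raising with the deal team.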

### Mode 3: Status update

The user (or the dataroom-watcher agent) provides a status update. Find the item by ID, then update its `status` and the checklist's `last_updated`.

```
/corporate-legal:closing-checklist
CP-002: Acme responded, consent form attached, needs countersignature
```
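
A minimal sketch of applying an update in that form, assuming one `ID: status` line per update and a checklist already parsed into a dict. The pattern and `apply_update` are hypothetical.

```python
import re
from datetime import date

# Assumption: updates look like "CP-002: free text".
UPDATE = re.compile(r"^(?P<id>[A-Z]+-\d+):\s*(?P<status>.+)$")


def apply_update(checklist: dict, line: str, today: date) -> dict:
    """Set one item's status and stamp last_updated (hypothetical helper)."""
    match = UPDATE.match(line.strip())
    if match is None:
        raise ValueError(f"expected 'ID: status', got: {line!r}")
    for section in ("conditions_precedent", "closing_deliverables"):
        for row in checklist.get(section, []):
            if row["id"] == match["id"]:
                row["status"] = match["status"]
                checklist["last_updated"] = today.isoformat()
                return row
    # Unknown ID: fail instead of silently creating a new item.
    raise KeyError(match["id"])
```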

### Mode 4: What's blocking

```markdown
[WORK-PRODUCT HEADER — per plugin config ## Outputs — differs by role; see `## Who's using this`]

> This status report is derived from the purchase agreement, diligence findings, and internal deal records. It inherits their privilege and confidentiality status — distribution beyond the privilege circle (counterparty, broader business teams) can waive privilege. Confirm the distribution list before sending.

## Closing Checklist Status — [Deal code] — [date]

**Target close:** [date] ([N] days out)
**Items:** [N] total — [N] done, [N] in progress, [N] not started

### 🔴 Blocking and at risk

| ID | Item | Due | Status | Days to due |
|---|---|---|---|---|
| [CP-XXX] | [item] | [date] | [status] | **[N]** |

### 🟡 Blocking, on track

[same table]

### ✅ Complete

[N] items — [collapsed list]

### Not blocking (post-closing, informational)

[N] items

---

**Critical path:** [The item(s) that, if they slip, push the close date]
```
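
Each item lands in exactly one of the template's four sections. Because `status` is freeform text, this sketch assumes two derived fields that are not in the checklist file: `state` (done, in progress, or not started) and an `at_risk` flag. `section_for` and `table_row` are hypothetical helpers.

```python
from datetime import date


def section_for(row: dict) -> str:
    """Pick the report section for a row (state and at_risk are assumed fields)."""
    if row["state"] == "done":
        return "Complete"  # assumption: done wins even for non-blocking items
    if not row["blocking"]:
        return "Not blocking"
    return "Blocking and at risk" if row["at_risk"] else "Blocking, on track"


def table_row(row: dict, today: date) -> str:
    """Render one line of the ID / Item / Due / Status / Days to due table."""
    days = (row["due"] - today).days  # negative when the item is overdue
    return f"| {row['id']} | {row['item']} | {row['due'].isoformat()} | {row['status']} | **{days}** |"
```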

## Critical path analysis

Not all blocking items are equal. A consent that takes 30 days to get is critical path. A good-standing certificate that takes 2 days is not, even though both are blocking.

For each blocking item, estimate time-to-complete. The ones where `(due date - today) < estimated time` are at risk. Those go at the top of every status report.
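
The test is equivalent to negative slack: days remaining minus days needed. A minimal sketch, assuming calendar days, an integer `est_days` field, and a normalized `state` field (both hypothetical); sorting worst slack first is also an assumption.

```python
from datetime import date


def slack_days(row: dict, today: date) -> int:
    """Days left until due, minus the estimated days still needed."""
    return (row["due"] - today).days - row["est_days"]  # est_days is an assumed field


def at_risk(rows: list, today: date) -> list:
    """Open blocking items with negative slack, worst first (hypothetical helper)."""
    risky = [
        row for row in rows
        if row["blocking"] and row["state"] != "done" and slack_days(row, today) < 0
    ]
    return sorted(risky, key=lambda row: slack_days(row, today))


# Illustrative only: due dates from the example file, estimates from the text.
example = [
    {"id": "CP-002", "due": date(2026, 4, 20), "est_days": 30, "blocking": True, "state": "in progress"},
    {"id": "CD-001", "due": date(2026, 4, 28), "est_days": 2, "blocking": True, "state": "not started"},
]
print([row["id"] for row in at_risk(example, date(2026, 4, 1))])  # ['CP-002']
```

With an assumed "today" of 2026-04-01, the consent has 19 days left against 30 needed (slack of -11), while the certificate has 27 against 2 (slack of 25).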

If the checklist has more than ~10 items, or any time the user asks: offer the dashboard (see CLAUDE.md `## Outputs → Dashboard offer for data-heavy outputs`). Shape the offer for this output — counts by status (done / in progress / not started / at risk), a critical-path view grouped by workstream, and a sortable grid with item, owner, due date, and days-to-due.
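
The trigger and the data behind the dashboard can be sketched as follows. It assumes a hard cutoff of 10 for "~10", `category` as the workstream, and derived `state` and `at_risk` fields; all function names are hypothetical.

```python
from collections import Counter, defaultdict


def should_offer_dashboard(rows: list, user_asked: bool) -> bool:
    """Offer on request, or above an assumed cutoff of 10 items."""
    return user_asked or len(rows) > 10


def dashboard_data(rows: list) -> dict:
    """Status counts plus at-risk IDs grouped by workstream (hypothetical helper)."""
    counts = Counter(row["state"] for row in rows)
    # At-risk items are also counted under their state, so the buckets overlap.
    counts["at risk"] = sum(1 for row in rows if row["at_risk"])
    by_workstream = defaultdict(list)
    for row in rows:
        if row["at_risk"]:
            by_workstream[row["category"]].append(row["id"])  # assumption: category = workstream
    return {"counts": dict(counts), "at_risk_by_workstream": dict(by_workstream)}
```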

## Integration: dataroom-watcher agent

The agent checks the checklist daily, pulls any status updates from email/Slack if connected, and posts the "what's blocking" report to the deal team channel. Mode 4 is the agent's output.

## Consequential-action gate (certify closing)

**Before producing a "ready to close / all CPs satisfied" certification or closing memo:** Read `## Who's using this` in `~/.claude/plugins/config/claude-for-legal/corporate-legal/CLAUDE.md`. If the Role is **Non-lawyer**, stop and say:

> Certifying that closing conditions have been satisfied (or producing a closing memo asserting this) has legal consequences — it's the signal that drives funds flow and post-closing obligations. Have you reviewed this with an attorney? If yes, proceed. If no, here's a brief to bring to them:
>
> - The full CP list with status (what's done, what's in progress, what's not started)
> - Anything where evidence of completion is weak or missing
> - Any waivers or side letters needed for items that won't close in time
> - Open questions (counterparty consents still pending, any MAC/bring-down risk)
> - What to ask the attorney (is this ready to call closed; are any conditions being walked past that shouldn't be; what needs to go on a schedule of exceptions)
>
> If you need to find an attorney, solicitor, barrister, or other authorised legal professional: contact your professional regulator (state bar in the US, SRA/Bar Standards Board in England & Wales, Law Society in Scotland/NI/Ireland/Canada/Australia, or your jurisdiction's equivalent) for a referral service.

Do not produce a final "ready to close" certification past this gate without an explicit yes. Status tracking and "what's blocking" reports do not require the gate.
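
As a decision rule, the gate might read as below. The output labels and `may_produce` are hypothetical, and the gate applies when the Role is Non-lawyer.

```python
# Hypothetical labels for the two gated outputs.
GATED_OUTPUTS = {"certification", "closing_memo"}


def may_produce(output: str, role: str, explicit_yes: bool) -> bool:
    """Return True if the output may be produced now (hypothetical helper)."""
    if output not in GATED_OUTPUTS:
        return True  # status tracking and "what's blocking" reports are ungated
    if not role.startswith("Non-lawyer"):
        return True  # the gate covers the Non-lawyer roles (with or without attorney access)
    return explicit_yes  # silence or an unclear answer must be passed as False
```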

---

## What this skill does not do

- It doesn't obtain consents, file forms, or draft documents. It tracks that they need to happen.
- It doesn't decide what's blocking — the purchase agreement decides that. This skill reads the agreement.
- It doesn't close the deal. It tells you when you can.
