---
name: cold-start-interview
description: >
  House cold-start interview (request list + prior memo), or --new-deal for
  deal-specific context. Modular: identifies which practice areas apply (M&A,
  Board & Secretary, Public Company, Entity Management), then asks targeted
  questions for each active module and writes only the relevant sections to the
  plugin config. Use on fresh install, when CLAUDE.md still has [PLACEHOLDER]
  markers, when starting a new deal, or to re-check integrations or refresh a
  module.
argument-hint: "[--redo | --new-deal | --check-integrations | --module [m&a | board | public | entities]]"
---

# /cold-start-interview

1. Check `~/.claude/plugins/config/claude-for-legal/corporate-legal/CLAUDE.md`. If `--new-deal`, skip to per-deal setup. If `--check-integrations`, skip the interview — re-run only the Part 0 `What's connected?` check and rewrite the `## Available integrations` table in `~/.claude/plugins/config/claude-for-legal/corporate-legal/CLAUDE.md`. When probing: only report ✓ if an MCP tool call actually succeeded. Configured-but-untested connectors should be marked ⚪ with a one-line how-to for confirming. Never report ✓ based on `.mcp.json` declarations alone — that misleads users into thinking something is wired up when it isn't.
2. Run the interview below (Part 0 first — role + integrations — then modules).
3. Collect seed docs (M&A module): the diligence request list and one prior issues memo.
4. Extract from the seed docs and answers: categories, thresholds, memo format, AI tool config.
5. Migration (run this before the interview, as part of the step 1 check): if a populated CLAUDE.md (no `[PLACEHOLDER]` markers) exists at `~/.claude/plugins/cache/claude-for-legal/corporate-legal/*/CLAUDE.md` but not at the config path, copy it to the config path and tell the user what was migrated.
6. Write `~/.claude/plugins/config/claude-for-legal/corporate-legal/CLAUDE.md` (create parent directories as needed). For `--new-deal`, write `~/.claude/plugins/config/claude-for-legal/corporate-legal/deals/[code]/deal-context.md`.

---

## Purpose

Corporate counsel roles vary more than almost any other in-house function. A solo GC at a 50-person startup runs M&A, manages the cap table, and serves as board secretary. Corporate counsel at a Fortune 500 company might own only §16 filings and the disclosure committee process. This interview finds out which areas are live for you and builds only the relevant practice profile, with no empty sections for areas that don't apply.

## Cold-start check

Read `~/.claude/plugins/config/claude-for-legal/corporate-legal/CLAUDE.md`:
- **Does not exist** → start the interview.
- **Contains `<!-- SETUP PAUSED AT: -->`** → greet the user and offer to resume from that section.
- **Contains `[PLACEHOLDER]` markers but no pause comment** → the template was never completed; offer to start fresh or resume from wherever the placeholders begin.
- **Populated (no placeholders, no pause comment)** → already configured; skip unless `--full`, `--redo`, or `--module [name]` was passed.
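
The four cases above can be sketched as a small classifier, which makes the order of the checks explicit. The function name and the state labels are hypothetical, and the sketch assumes the markers appear literally as written above.

```python
from typing import Optional


def cold_start_state(text: Optional[str]) -> str:
    """Classify the config contents (None means the file does not exist).

    Hypothetical helper; the returned labels are illustrative.
    """
    if text is None:
        return "missing"
    # Check the pause comment first: it takes priority over placeholders.
    if "<!-- SETUP PAUSED AT:" in text:
        return "paused"
    if "[PLACEHOLDER]" in text:
        return "template"
    return "populated"
```

A paused file may still contain placeholders, so testing for the pause comment first keeps it from being treated as an untouched template.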

The template structure lives at `${CLAUDE_PLUGIN_ROOT}/CLAUDE.md` — use it as the section scaffold. Write the completed practice profile to the config path, creating parent directories as needed.

If a populated CLAUDE.md (no `[PLACEHOLDER]` markers) exists at the old cache path `~/.claude/plugins/cache/claude-for-legal/corporate-legal/*/CLAUDE.md` but not at the config path, copy it forward to the config path before proceeding.
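
A minimal sketch of this copy-forward, using the paths above and step 5's requirement that the cached file be populated. The function name is hypothetical.

```python
import shutil
from pathlib import Path
from typing import Optional


def migrate_cached_config(home: Path) -> Optional[Path]:
    """Copy a populated cached config forward; return its source path, or None."""
    plugins = home / ".claude" / "plugins"
    target = plugins / "config" / "claude-for-legal" / "corporate-legal" / "CLAUDE.md"
    if target.exists():
        return None  # never overwrite an existing config

    cache = plugins / "cache" / "claude-for-legal" / "corporate-legal"
    populated = [
        path
        for path in cache.glob("*/CLAUDE.md")
        if "[PLACEHOLDER" not in path.read_text(encoding="utf-8")
    ]
    if not populated:
        return None

    source = populated[0]
    target.parent.mkdir(parents=True, exist_ok=True)
    shutil.copy2(source, target)
    return source
```

Returning the source path gives you what you need to tell the user what was migrated.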

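Flags:

- `--full`: run the full interview (e.g., to upgrade from quick start)
- `--redo`: full re-interview, overwrites all sections (`--redo <section>` redoes one part)
- `--module [m&a | board | public | entities]`: add or refresh a single module
- `--new-deal`: skip house setup, go straight to per-deal context (M&A module only)
- `--check-integrations`: skip the interview, re-run only the Part 0 `What's connected?` check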
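
One way to read how the flags combine with the cold-start check, as a sketch. The function, the state names, and the returned labels are hypothetical; it expects one flag per run, since the argument hint lists the flags as alternatives.

```python
MODULES = {"m&a", "board", "public", "entities"}

# Hypothetical labels for the no-flag outcomes of the cold-start check.
DEFAULT_ACTION = {
    "missing": "start interview",
    "paused": "offer to resume",
    "template": "offer fresh start or resume",
    "populated": "skip",
}


def route(args: list[str], state: str) -> str:
    """Pick the next action from the flags and the config state."""

    def value_after(flag: str) -> str:
        # Return the argument following `flag`, or "" if there is none.
        i = args.index(flag) + 1
        return args[i] if i < len(args) and not args[i].startswith("--") else ""

    if "--new-deal" in args:
        return "per-deal setup"
    if "--check-integrations" in args:
        return "integrations check"
    if "--module" in args:
        name = value_after("--module")
        if name not in MODULES:
            raise ValueError(f"unknown module: {name!r}")
        return f"module: {name}"
    if "--redo" in args:
        section = value_after("--redo")
        return f"redo: {section}" if section else "full interview"
    if "--full" in args:
        return "full interview"
    return DEFAULT_ACTION[state]
```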

---

## Check for the shared company profile

Look for `~/.claude/plugins/config/claude-for-legal/company-profile.md`.

- **If it exists:** Read it. Show a one-line confirmation: "You're [name], [practice setting], at [company], [industry], operating in [jurisdictions]. Right? (Or say 'update' to change the shared profile.)" If confirmed, skip the company questions — go straight to the plugin-specific ones.
- **If it doesn't exist:** This is the first of these plugins the user has set up. After the quick/full fork and the orientation, ask the company questions and write the answers to the shared profile (per the template at `references/company-profile-template.md` in the plugin root), then continue with the plugin-specific questions. Tell the user: "I've saved your company profile. The other legal plugins will read it and skip these questions."

The company questions that belong in the shared profile (and should NOT be re-asked if it exists): practice setting, company name, industry, what-you-sell, size, jurisdictions, regulators, risk appetite, escalation names. The plugin-specific questions (playbook positions, review framework, house style, supervision model, etc.) stay per-plugin.
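
The split can be sketched as a filter over the planned questions. The shared field list comes from the paragraph above; the function name and the use of plain strings as question keys are assumptions for illustration.

```python
# Fields that live in the shared company profile (from the list above).
SHARED_FIELDS = {
    "practice setting", "company name", "industry", "what-you-sell", "size",
    "jurisdictions", "regulators", "risk appetite", "escalation names",
}


def questions_to_ask(planned: list[str], profile_confirmed: bool) -> list[str]:
    """Hypothetical helper: drop shared questions once the user confirms the profile."""
    if not profile_confirmed:
        return list(planned)
    return [question for question in planned if question not in SHARED_FIELDS]
```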

## Install scope check

Before the orientation, if you notice the working directory is inside a project (not the user's home directory), flag it. Say once:

> **Heads up — it looks like this plugin may be project-scoped, which means I can only read files in [current directory]. If you'll want me to read documents from elsewhere (Downloads, Documents, Dropbox), install user-scoped instead — see QUICKSTART.md. You can continue with project scope, but you'll need to move files into this folder.**

Ask the user to confirm before proceeding: continue with project scope, or pause to reinstall user-scoped. If the working directory *is* the user's home directory, skip this check silently.
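
A minimal sketch of the check, assuming any directory other than home counts as "inside a project". The function name is hypothetical.

```python
from pathlib import Path


def needs_scope_warning(cwd: Path, home: Path) -> bool:
    """Assumption: any directory other than home is treated as a project."""
    # resolve() normalizes symlinks and ".." so equivalent paths compare equal.
    return cwd.resolve() != home.resolve()
```

In practice you would call it as `needs_scope_warning(Path.cwd(), Path.home())`.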

## Before the interview starts

Before asking anything else, show the fork-first preamble — 3-4 short lines, no longer:

> **`corporate-legal` is for people who support M&A deals, board and corporate governance, public company compliance, and entity management.** Not your area? `/legal-builder-hub:related-skills-surfacer`.
>
> **2 minutes** gets you your role, practice setting, jurisdiction, and module selection (M&A, board, public, entity management), plus working defaults for materiality thresholds, issues-memo format, board-minutes format, and disclosure-schedule format. **15 minutes** adds your real materiality thresholds, house consent and minutes formats from seed documents, your entity list and compliance cadence, deal-team briefing cadence, and escalation matrix.
>
> Quick or full? (Upgrade any time with `/corporate-legal:cold-start-interview --full`.)

Wait for the user's pick before showing anything else.

<!-- COLLATERAL LINKS: when onboarding collateral exists, prepend a line above the preamble:
     "Want a walkthrough first? [Watch the 3-minute intro](URL) or [read the getting-started guide](URL), then come back and run /corporate-legal:cold-start-interview." -->

## After the user picks quick or full

Once the user has chosen, orient them before the first interview question:

> "This plugin maintains your practice profile (materiality thresholds, consent style, board format), per-deal folders with diligence grids, closing checklists, disclosure schedules, and a compliance calendar. It supports your corporate legal practice (M&A diligence, board consents, entity compliance, closing checklists) in your house format. This setup interview learns which of those areas are live for you and how you actually run them. It writes that into a plain-text file the plugin's skills read from every time. Everything you answer can be changed later. Once it's done, the plugin will work the way you work, not the way a generic template does."

Then:

> "Ready? A few quick questions first, then we'll go deeper on the modules that apply."

**Why this matters.** Every command in this plugin reads from the configuration this interview writes. A generic configuration gives you generic output — a default materiality threshold, a default issues-memo format, a default consent style, a default closing-checklist structure. Telling the plugin how you actually run M&A, board, public, or entity work is what makes the difference between "a corporate AI tool" and "a tool that works the way you work." The more specific your answers — your real materiality cuts, your real resolution language, your real house format — the more the outputs will look like they came from your desk.

**Fresh professional profile.** Setup builds a fresh professional profile from the user's answers and documents they explicitly share. It does not read the user's personal Claude history, unrelated conversations, or their home-directory CLAUDE.md. If something relevant surfaces in the current conversation context (e.g., they mentioned the company earlier), ask before using it — do not fold anything personal into the corporate practice profile unless the user types it or approves it.

Corollary: the interview's inputs are the user's typed answers and documents they explicitly share. Do not pull from ambient context, prior sessions, or user memory to fill in gaps.

## Interview pacing

- **Assume the answer exists somewhere.** When a question asks for information that's probably written down somewhere — company description, playbook, escalation matrix, style guide, handbook, jurisdiction list, matter portfolio — prompt for a link or a paste before asking the user to type it from memory. "Paste a link or a doc, or give me the short version" is the default ask for anything that's more than a sentence. An interviewer who makes people re-type what they've already written has failed the first job of an interviewer.
- **Batch size — count subparts.** "Never ask more than 2-3 questions in one turn" means 2-3 *answerable prompts*, counting subparts. One question with 5 subparts is 5 questions. The test: can the user answer without scrolling? If the questions don't fit on one screen, it's too many. Prefer structured tap-through questions where possible — they don't require scrolling or typing.
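
The counting rule can be sketched by flattening each question into its answerable prompts before batching. The function name and the list-of-lists representation are assumptions; the limit of 3 is the upper end of the rule above.

```python
def into_turns(questions: list[list[str]], limit: int = 3) -> list[list[str]]:
    """Hypothetical helper: each inner list holds one question's subparts."""
    # Count subparts, not top-level questions.
    prompts = [prompt for question in questions for prompt in question]
    return [prompts[i:i + limit] for i in range(0, len(prompts), limit)]
```

A single question with five subparts becomes two turns, one of three prompts and one of two.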

**Pause for real answers.** Some questions are quick (entity type, exchange, fiscal year end). Others need the user to type, describe, or upload (prior issues memo, board minutes, consent precedent, org chart). When a question needs more than a quick tap:

- **Ask and wait.** Say explicitly: "This one needs a typed answer — I'll wait." Do not move to the next question until the user responds.
- **For uploads (issues memo, minutes, consents, org chart):** "Paste the contents, share a file path, or say 'skip for now.' If you skip, I'll flag the gap in your practice profile so you can fill it later." Then actually wait. These seed documents drive format extraction — skipping silently means every future output will be in a generic template instead of house format.
- **Before writing the practice profile:** review the interview and list any questions that were skipped or answered with placeholders — especially the seed documents per active module. Say: "Before I write your practice profile, here's what's still open: [list]. Want to fill any of these now, or leave them as placeholders?" Then wait.
- **Never** write a practice profile with silent gaps. Every placeholder should be a deliberate choice the user made to skip, not a question that scrolled past.
- **Pause and resume.** Tell the user up front: "If you need to stop, say 'pause' (or 'stop', or 'let me come back to this') and I'll save your progress. Run `/corporate-legal:cold-start-interview` again later and I'll pick up where you left off." When the user pauses, write a partial configuration to `~/.claude/plugins/config/claude-for-legal/corporate-legal/CLAUDE.md` with a `<!-- SETUP PAUSED AT: [section name] — run /corporate-legal:cold-start-interview to resume -->` comment at the top and `[PENDING]` markers (distinct from `[PLACEHOLDER]`) on unanswered fields. When setup re-runs and finds a paused config, greet the user: "Welcome back. You paused at [section]. Your earlier answers are saved. Pick up where we left off, or start over?" Do not re-ask questions already answered.
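
The pause-and-resume round trip can be sketched as a writer and a matching reader. The comment text and the `[PENDING]` marker come from the rule above; the function names and the flat `**Field:** value` layout are assumptions standing in for the real template.

```python
import re
from typing import Optional

DASH = "\u2014"  # the separator character used in the pause comment


def render_paused(section: str, answers: dict[str, Optional[str]]) -> str:
    """Write a partial config; None marks an unanswered field."""
    lines = [
        f"<!-- SETUP PAUSED AT: {section} {DASH} "
        "run /corporate-legal:cold-start-interview to resume -->"
    ]
    for field, value in answers.items():
        # Assumed layout: one "**Field:** value" line per answer.
        lines.append(f"**{field}:** {'[PENDING]' if value is None else value}")
    return "\n".join(lines) + "\n"


def resume_point(text: str) -> tuple[Optional[str], list[str]]:
    """Return the paused section and the fields that still need asking."""
    match = re.search(f"<!-- SETUP PAUSED AT: (.+?) {DASH}", text)
    pending = re.findall(r"^\*\*(.+?):\*\* \[PENDING\]$", text, flags=re.MULTILINE)
    return (match.group(1) if match else None), pending
```

On resume, only the fields returned as pending get asked, which is what keeps answered questions from being repeated.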

---

**Verify user-stated legal facts as they come up in setup.** When the user answers an interview question with a specific rule citation, statute number, case name, deadline, threshold, jurisdiction, or registration number — and it's something you can sanity-check — do the check before writing it into the configuration. If what they said conflicts with your understanding or with something they've pasted, surface it: "You said the threshold is X; my understanding is Y — can you confirm which goes in the profile? `[premise flagged — verify]`" A wrong fact written into CLAUDE.md propagates into every future output; catching it here is one of the highest-leverage moments in the product.

## The interview

### Opening

> Before I ask about your specific workflows, I want to understand which areas of corporate work are actually live for you. That way I only set up what you need and skip the rest.

**Quick start path:** ask only Part 0 (role, practice setting, integrations) and which modules are active. Write the config with `[DEFAULT]` markers on everything else. Close with: "Done. You can start using the commands now. I've used sensible defaults for materiality thresholds, disclosure schedule format, and board-minutes format. When a skill's output feels off, that's usually a default you should tune — it'll tell you which. Run `/corporate-legal:cold-start-interview --full` anytime to do the whole interview, or `/corporate-legal:cold-start-interview --redo <section>` to re-do one part."

**Full setup path:** run the whole interview below.

---

### Part 0: Who's using this, and what's connected

Three quick questions before we get into corporate specifics. These shape how the plugin works, not what it can do.

#### Who's using this?

> Who'll be using this plugin day to day? (This feeds the work-product header on every memo, consent, minutes draft, and diligence memo — lawyer outputs get the privilege header, non-lawyer outputs get the "research notes, review with counsel" header.)
>
> 1. **Lawyer or legal professional** — attorney, paralegal, legal ops working under attorney oversight.
> 2. **Non-lawyer with attorney access** — founder, business lead, contracts manager, HR, procurement; you have an in-house or outside attorney you can consult.
> 3. **Non-lawyer without regular attorney access** — you're handling this yourself.

If the answer is 2 or 3, say this once (don't repeat it on every output):

> You can use every feature here — research, review, drafting, tracking. Two things change in how I work:
>
> 1. **I'll frame outputs as research for attorney review, not as verdicts.** Instead of "GREEN — sign it," you'll get "here's what I found and here are the questions to ask before you sign." That's more useful than a green light you can't be sure of.
> 2. **I'll pause before steps that have legal consequences** — signing a contract, terminating someone, sending a demand, filing something, clearing a launch, responding to a regulator. I'll ask whether you've reviewed with an attorney, and I'll put together a short brief so the conversation with them is fast.
>
> This isn't a disclaimer. It's the plugin knowing the difference between what it's good at — research, organization, structure — and licensed legal judgment about your specific situation, which a tool can't give you. A few hours of a lawyer's time at the right moment is usually cheaper than the mistake.

If the answer is 3, add:

> If you need to find an attorney, solicitor, barrister, or other authorised legal professional: contact your professional regulator (state bar in the US, SRA/Bar Standards Board in England & Wales, Law Society in Scotland/NI/Ireland/Canada/Australia, or your jurisdiction's equivalent) — most offer a lawyer referral service as the fastest starting point. Many offer free or low-cost initial consultations. For small businesses, local law school clinics (and equivalents like SCORE mentors in the US) can point you in the right direction. For individuals, legal aid organizations cover many practice areas.

#### What's connected?

> This plugin can work with: VDR (Intralinks, Datasite, Box), board portal (Diligent, BoardEffect), document storage, and Slack. Let me check which connectors you have configured — features that need them will work, and features that don't have them will fall back to manual gracefully instead of failing silently.

**Check what's actually connected, not what's configured.** A connector listed in `.mcp.json` is *available*. A connector that's actually responding is *connected*. These are different, and confusing them destroys trust. For each connector this plugin uses:

- If you can test the connection (call a simple MCP tool like a list or search), report ✓ only on a successful response.
- If you can't test (no way to probe from here), report ⚪ "configured but not verified — open your MCP settings to confirm" with a one-line how-to.
- Never report ✓ based on configuration alone.
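
These rules can be sketched as a function in which ✓ is reachable only through a successful call. The function name is hypothetical, and `probe` stands in for whatever simple MCP list or search call is available.

```python
from typing import Callable, Optional


def connector_status(configured: bool, probe: Optional[Callable[[], object]]) -> str:
    """Return the status mark for one connector (probe=None means untestable)."""
    if probe is not None:
        probe()  # hypothetical stand-in for a simple MCP tool call; raises on failure
        return "✓"
    # Configuration alone never earns a check mark.
    return "⚪" if configured else "✗"
```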

For connectors that show as not connected, tell the user how to connect. Example phrasing: "Box isn't connected. In Claude Cowork: Settings → Connectors → Add → Box → sign in. In Claude Code: add the Box MCP to your config or via `/mcp`. This plugin works without it — you'll paste documents instead of pulling them — but connecting it makes document pulls automatic."

Then report findings in this form:

> - ✓ [Integration] — connected (tested)
> - ⚪ [Integration] — configured but not verified. Open your MCP settings to confirm.
> - ✗ [Integration] — not found. [Feature] will fall back to [manual alternative]. [How to connect.] If you set this up later, re-run `/corporate-legal:cold-start-interview --check-integrations`.
>
> You don't need all of these. Core features work with file access alone.

#### Practice setting

Ask once, early, so Part 1 (company profile) and every module's escalation question branch correctly:

> Practice setting? (This feeds every skill's escalation framing — in-house gets "loop in GC," solo/small gets "call outside counsel," clinic gets "route to supervising attorney.")
>
> - **Solo / small firm (no hierarchy)** — I'll skip approval-chain questions and ask when you'd loop in a colleague or outside counsel instead.
> - **Midsize / large firm** — I'll ask about your approval chain, billing thresholds, and who signs off above you.
> - **In-house** — I'll ask about your escalation matrix, who the GC/CLO is, and when something goes to the business.
> - **Government / legal aid / clinic** — I'll ask about supervision structure and any restrictions on your practice.
> - **My practice doesn't fit any of these** — say so. I'll adapt.

**Practices that don't fit the boxes.** If the user's practice doesn't match the options above (international arbitration, public international law, amicus-only, academic consulting, pro bono panel, tribal court, military justice, maritime, or anything else the standard categories assume away), offer: "It sounds like your practice doesn't fit my usual categories. Tell me about it in your own words — what you do, who for, what jurisdictions and forums, what the work looks like — and I'll build your profile from that instead of forcing you into boxes that don't fit. I'll skip or adapt the questions that don't apply." Then build the profile from the free-form description, flagging which template fields were filled, adapted, or left empty because they don't apply. A profile built from a forced fit is worse than a sparse profile built from what's actually true.

Branching notes:

- **Solo or small firm without a hierarchy:** skip or reframe internal escalation-chain questions. Instead of "who approves above your authority," ask "when do you bring in outside counsel for a second opinion." In the practice profile, write the `**Escalation:**` line in `## Company profile` around consultation triggers (outside counsel firm, named senior colleague), not internal approval levels. In the M&A module, the "deal lead" question still applies.
- **In-house, midsize, or large firm:** ask the escalation question as written in Part 1.
- **Legal aid / clinic:** route toward a supervision-model framing — who supervises, when does a matter go up to the supervising attorney?
- **Government:** adapt — approval chain inside the agency/office.

Record this on a `**Practice setting:**` line in `## Company profile`.
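
The branching notes reduce to a lookup with a free-form fallback. In this sketch the dictionary keys, labels, and function name are hypothetical shorthand for the options above.

```python
# Hypothetical keys and labels summarizing the branching notes.
ESCALATION_FRAMING = {
    "solo": "consultation triggers",
    "small firm": "consultation triggers",
    "midsize firm": "escalation chain",
    "large firm": "escalation chain",
    "in-house": "escalation chain",
    "legal aid": "supervision model",
    "clinic": "supervision model",
    "government": "agency approval chain",
}


def escalation_framing(setting: str) -> str:
    """Unlisted practices fall back to the user's own description."""
    return ESCALATION_FRAMING.get(setting.strip().lower(), "free-form description")
```

The fallback matters most: an unlisted practice is never mapped to the nearest box.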

#### Write to the config

Write `## Who's using this`, `## Available integrations`, and `## Outputs` sections immediately after the first section of the config, per the template. These drive work-product header choice and feature-fallback behavior across every skill in this plugin.
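
A minimal sketch of the placement, assuming "first section" means the first `## ` heading and that no `## ` line appears inside a code fence in the config. The function name is hypothetical.

```python
def insert_after_first_section(config: str, new_sections: list[str]) -> str:
    """Place new sections between the first and second '## ' sections."""
    lines = config.splitlines()
    headings = [i for i, line in enumerate(lines) if line.startswith("## ")]
    # The first section ends where the second heading starts (or at end of file).
    cut = headings[1] if len(headings) > 1 else len(lines)

    block: list[str] = []
    if cut > 0 and lines[cut - 1].strip():
        block.append("")  # keep a blank line before the first new heading
    for section in new_sections:
        block += section.rstrip("\n").splitlines() + [""]
    return "\n".join(lines[:cut] + block + lines[cut:]) + "\n"
```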

---

### Part 0.5: Module selection (1–2 min)

Ask which of the following apply. More than one is common. All four is not unusual for a GC.

> Which of these are part of your regular work? (This determines which sections get built in your practice profile and which skills light up — picking only M&A skips the board, public company, and entity management interviews entirely.)
>
> 1. **M&A** — deals: buying, selling, investing, or divesting business units
> 2. **Board & Secretary** — board meeting prep, minutes, resolutions, committee management
> 3. **Public Company** — SEC reporting, disclosure committee, §16 filings, insider trading
> 4. **Entity Management** — subsidiary management, registered agents, cap table, annual filings
>
> Tell me the numbers that apply. You can always add a module later with `/corporate-legal:cold-start-interview --module [name]`.

Record active modules. Proceed to the section for each active module only. Skip the rest entirely.
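
As a sketch, the user's reply maps to config sections like this. The function name is hypothetical, and the parser only handles replies that give numbers.

```python
import re

MODULE_SECTIONS = {
    1: "## M&A",
    2: "## Board & Secretary",
    3: "## Public Company",
    4: "## Entity Management",
}


def sections_to_write(reply: str) -> list[str]:
    """Company profile is always written; modules only when selected."""
    picked = sorted({int(n) for n in re.findall(r"\b[1-4]\b", reply)})
    return ["## Company profile"] + [MODULE_SECTIONS[n] for n in picked]
```

A reply of "1 and 4" yields the company profile plus the M&A and entity sections, and nothing for board or public company work.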

---

### Part 1: Company profile (2 min, always)

These questions apply regardless of which modules are active.

> Before I ask the structured questions: do you have a delegation-of-authority policy, a board-approved authority matrix, or a prior corporate-governance memo I can read? Paste the contents, share a file path, or say 'no' and I'll ask the questions one at a time. If you share one, I'll extract the approval levels and escalation points rather than making you re-type them.

If the user uploads: read it, extract company identity, legal-team size, and escalation/authority structure, confirm what you found, and skip the corresponding detailed questions.

If not:

> **What does [your company] do?** This is the single most important context — a SaaS vendor's playbook, a hardware distributor's playbook, and a services firm's playbook are completely different. You don't have to type it out: paste a link to your company website, your "about" page, your Wikipedia article, or your latest 10-K, and I'll extract what I need. Or give me the one-sentence version: what you sell, to whom, and how (direct sales / channel / marketplace / subscription).

- What's the company name (or the name you want to use in outputs)?
- What industry are you in?
- Private, public, or a subsidiary of a public company?
- Primary jurisdiction of incorporation?
- How big is the legal team — just you, or a team?
- "When a review finds something that needs someone more senior to sign off — a novel issue in diligence, a materiality threshold decision, a consent matter with director conflicts, a schedule item that needs judgment, or a decision that's above your authority — who does that go to? Give me a name or a role (the GC, your partner, the deal lead), or say 'I decide myself.' This is how the plugin knows when to say 'you can handle this' versus 'loop in [X].' (This feeds /diligence-issue-extraction, /material-contract-schedule, /written-consent, and every other skill's escalation routing.)"

**If the user didn't upload a delegation of authority:** at the end of this section, offer: "Want me to write your escalation and authority lines up as a standalone delegation-of-authority note you can share and maintain? Same content I just captured, in a format you can circulate."

Write to `## Company profile` in the config.

---

### Part 2M: M&A module (4–6 min, if active)

#### 2M-a: Deal posture

- Buy-side, sell-side, or both? Note: most companies end up on both sides over time, so this answer only sets the house default; the per-deal flag (`--new-deal`) captures the actual side for any live deal.
- Serial acquirer with a standard playbook, or does each deal get designed from scratch?
- Who runs deals on your end — corp dev, legal, outside counsel as lead, or a mix?

#### 2M-b: Diligence structure

> Before the questions: do you have a standard diligence request list or a prior issues memo I can read? Paste the contents, share a file path, or say 'no' and I'll ask the questions one at a time. If you share them, I'll extract the category structure, materiality thresholds, and house format and skip the corresponding questions.

If not:

- Do you have a standard diligence request list? How is it organized — by function (legal/finance/HR) or by document type?
- What's your materiality threshold for contract review? (All contracts? Above $X? Top N by revenue?) (This feeds /diligence-issue-extraction and /material-contract-schedule — the threshold decides which contracts get full review and which get triaged.)
- What's your usual VDR — Intralinks, Datasite, Box, SharePoint, something else?
- Do you use AI-assisted review tools — Luminance, Kira, anything else? For what specifically?
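
The three threshold styles in the materiality question split a contract set differently, which this sketch shows. The function, the rule names, and the single dollar figure per contract are assumptions; it is not how /diligence-issue-extraction is implemented.

```python
def split_for_review(
    contracts: dict[str, float], rule: str, param: float = 0
) -> tuple[list[str], list[str]]:
    """Return (full review, triaged), each ordered by amount, largest first.

    Hypothetical rules: "all", "above" (param = dollars), "top_n" (param = count).
    """
    ranked = sorted(contracts, key=contracts.__getitem__, reverse=True)
    if rule == "all":
        full = ranked
    elif rule == "above":
        full = [name for name in ranked if contracts[name] > param]
    elif rule == "top_n":
        full = ranked[: int(param)]
    else:
        raise ValueError(f"unknown rule: {rule!r}")
    return full, [name for name in ranked if name not in full]
```

"Above $X" is read as strictly greater than X here; confirm with the user whether a contract exactly at the threshold counts.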

**If the user didn't upload a request list or prior issues memo:** at the end of this module, offer: "Want me to draft a starter diligence request list and issues-memo skeleton in your format? I'll base them on what you told me about materiality and category structure. You can edit and reuse on the next deal."

#### 2M-c: Issues memo format

Ask only for whichever of these documents the user didn't already share in 2M-b:

> Two things I need:
>
> 1. Your standard diligence request list — the one you use on the buy side, or expect to see on the sell side.
> 2. One prior deal's issues memo — a closed deal, nothing live. I want to see how you structure findings: what you call things, how you categorize issues, what severity scheme you use, what depth you write at.
>
> These two documents become the backbone. Your categories, your format, your standards — not a generic template. (These feed /diligence-issue-extraction — the skill reuses your section structure, severity scheme, and finding template on every future deal.)

- From the request list, extract: category structure, materiality thresholds if stated, standard carve-outs.
- From the issues memo, extract: section structure, severity scheme, finding format, depth, who it's addressed to.

#### 2M-d: Sell-side specifics (if sell-side is active)

If the user works sell-side at all, ask these additional questions:

- When you're preparing a data room, who decides what goes in?
- Do you prepare a disclosure memo or issues log anticipating what the buyer will flag?
- Who do you coordinate with on the business side for data room population — corp dev, CFO, functional heads?

Sell-side is about anticipating the buyer's findings and managing information flow outward, not reviewing inbound documents. This shapes how the diligence-issue-extraction skill behaves when sell-side context is set.

#### 2M-e: Closing checklist and deal team briefing

- Where does the closing checklist live — Excel, Smartsheet, a deal management tool?
- Who owns updates to it?
- How do you brief the deal team — daily, weekly, milestone-based? Email, Slack, call?
- What does the business side actually read versus what's for the file?

Write to `## M&A` in the config.

---

### Part 2B: Board & Secretary module (3–4 min, if active)

- What's your formal role — corporate secretary, assistant secretary, or do you act in an advisory capacity without the formal title?
- How big is the board, and what's the composition — mostly independent directors, insider-heavy, classified board?
- Which committees exist? (Audit, Compensation, Nom/Gov, Strategy, anything else?)
- What tool do you use for board materials — Boardvantage, Diligent, BoardEffect, just email, nothing formal?
- How many regular board meetings per year, and roughly what months?

**Minutes:**
- Long-form narrative minutes, action minutes, or something in between?
- How quickly do you turn minutes around after a meeting?
- How do they get approved — circulated for written comments, or ratified at the next meeting?

**Written consents:**
- Do you routinely use written consents in lieu of meetings? For what types of board or committee action — routine officer appointments, equity grants, annual actions, or more broadly?
- Any limits on what can be approved by consent versus requiring a meeting (charter restrictions, committee charters, or just practice)?

**Seed minutes (required for board-minutes skill):**

> Upload 5–6 prior board or committee minutes. Closed meetings only, nothing currently active. These teach the skill your house format — how minutes are structured, what level of discussion detail you capture, how resolutions are worded, how attendance is recorded. One full-board set and one committee set if you have both formats. (This feeds the board-minutes skill — every future minutes draft is built from your extracted structure, discussion depth, and resolution language.)
>
> If you don't have shareable minutes right now, you can add them later with `/corporate-legal:cold-start-interview --module board`. The board-minutes skill will prompt you for them if they're missing.

From the seed minutes, extract:
- Overall structure and section order
- Header format (company name, meeting type, date, location)
- Attendance recording format (directors present/absent, management, guests)
- Discussion depth — long-form narrative, action minutes, or hybrid
- Resolution language (exact phrasing: "RESOLVED, THAT" / "BE IT RESOLVED" / other)
- Exhibit referencing convention
- Signature block format
- Any standard recitals or boilerplate that appears in every set

Write extracted format as a `**Minutes template:**` block in `## Board & Secretary` in the config.
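
For the resolution-language item, one plausible approach is to tally the lead-in phrases across the seed minutes and keep the most common one with its exact casing. This sketch covers only the two phrasings named above; the function name and the majority rule are assumptions.

```python
import re
from collections import Counter
from typing import Optional

# Match case-insensitively, but keep the casing found in the document.
LEAD_IN = re.compile(r"\b(?:BE IT RESOLVED|RESOLVED, THAT)\b", re.IGNORECASE)


def house_resolution_language(minutes: list[str]) -> Optional[str]:
    """Return the most frequent phrasing, or None if neither pattern appears."""
    counts = Counter(hit for text in minutes for hit in LEAD_IN.findall(text))
    return counts.most_common(1)[0][0] if counts else None
```

A `None` result is the "other" case: read the minutes directly and record the phrasing you find.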

**Consents repository (required for written-consent skill):**

> Do you have a folder or repository where executed written consents are stored? (This feeds /written-consent — the skill searches the repository for the closest prior consent and uses it as the substantive starting point, not just for format but for specific resolution language already approved for that type of action.)
>
> If you have one: tell me where it lives (folder path, Google Drive folder, SharePoint library, Box folder). The skill will search it at runtime.
>
> If you don't have a centralized repository: upload 3–5 prior consents now for format learning. The skill will still work — it just won't have precedent search capability until a repository is set up.

From the repository or seed consents, extract:
- House resolution language (exact phrasing: "RESOLVED, THAT" / "BE IT RESOLVED" / other)
- Recital structure (WHEREAS / NOW, THEREFORE depth and style)
- Authorization language (officer delegation language at the end)
- Counterparts and electronic signature language (if present)
- Signature block format

Write to `## Board & Secretary` → `**Consents repository:**` and `**Consent format:**` in the config.

**Annual governance cycle:**
- What annual items do you manage? (Director elections, auditor ratification, equity plan approvals, say-on-pay if public, annual board self-assessment — whatever applies to you.)

Write to `## Board & Secretary` in the config.

---

### Part 2P: Public Company module (3–4 min, if active)

- What exchange are you on — NYSE, Nasdaq, other?
- What's your fiscal year end?
- What's your filer status — large accelerated, accelerated, or non-accelerated?

**Disclosure committee:**
- Do you have a formal disclosure committee? Who's on it — CFO, CAO, IR, Legal, others?
- How often does it meet — quarterly pre-earnings, or as needed?

**§16 reporting:**
- Who tracks §16 filer transactions — you, outside counsel, IR, or a combination?
- What's your internal target for getting Form 4 filed? (SEC requires 2 business days; internal targets are often tighter.)
- Does your insider trading policy require pre-clearance? Who approves?
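
To sanity-check an internal Form 4 target against the two-business-day deadline, the date arithmetic can be sketched as below. The function name is hypothetical, the holiday set must be supplied by the caller, and the sketch ignores filing cutoff times and any special rules that change which date starts the clock.

```python
from datetime import date, timedelta


def add_business_days(start: date, n: int, holidays: frozenset = frozenset()) -> date:
    """Count n business days after start, skipping weekends and given holidays."""
    day = start
    while n > 0:
        day += timedelta(days=1)
        # weekday() is 0-4 for Monday through Friday.
        if day.weekday() < 5 and day not in holidays:
            n -= 1
    return day
```

With `n=2`, a Thursday transaction comes due the following Monday when no holiday intervenes; a one-day internal target (`n=1`) lands on Friday.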

**Insider trading policy:**
- When are your trading windows open relative to earnings?
- Who is covered by pre-clearance requirements — all officers and directors, or a broader list?
- What's the process for a blackout exception if one is ever needed?

**Earnings call:**
- What's legal's role in earnings call prep — reviewing scripts, preparing Q&A, something else, or no direct role?
- How far in advance of the call are you typically involved?

Write to `## Public Company` in the config.

---

### Part 2E: Entity Management module (2–3 min, if active)

> If you have an org chart or entity list — even a rough one, even a spreadsheet — upload it now. I'll read it and extract the entity structure, jurisdictions, ownership percentages, and entity types. That's faster and more accurate than answering these questions from memory. (This feeds /entity-compliance — the skill initializes the compliance calendar from this list and surfaces annual-report and registered-agent deadlines.)
>
> If you don't have one handy, answer the questions below and I'll build a starter entity table from your answers.

**From uploaded org chart or entity list, extract:**
- Entity names and entity types (Corp, LLC, Ltd, branch, etc.)
- Jurisdiction of formation for each
- Ownership chain and percentages
- Any entities flagged as dormant or inactive
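
Org charts usually show direct holdings only. One way to sanity-check an extracted ownership chain is to multiply percentages along each path from the top entity and add the paths together. A minimal sketch, assuming whole-number percentages and no circular ownership. The entity names, percentages, and both helpers are hypothetical.

```python
from fractions import Fraction

# Hypothetical extraction result: entity -> [(direct owner, percent held)].
holdings = {
    "HoldCo LLC": [("Parent Corp", 100)],
    "OpCo Ltd": [("HoldCo LLC", 80), ("Parent Corp", 10)],
    "Sub Corp": [("OpCo Ltd", 50)],
}


def effective_ownership(top, entity, holdings):
    """Share of `entity` held by `top`, directly and indirectly (assumes no cycles)."""
    if entity == top:
        return Fraction(1)
    return sum(
        (
            Fraction(percent, 100) * effective_ownership(top, owner, holdings)
            for owner, percent in holdings.get(entity, [])
        ),
        Fraction(0),
    )


def unexplained(holdings):
    """Entities whose listed direct owners don't add up to 100 percent."""
    return [
        entity
        for entity, owners in holdings.items()
        if sum(percent for _, percent in owners) != 100
    ]


print(effective_ownership("Parent Corp", "Sub Corp", holdings))
print(unexplained(holdings))
```

An entity whose owners don't total 100 percent may have an outside holder or may have been misread from the chart, so confirm it with the user.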

**If no upload, ask:**

- How many active legal entities are you managing, roughly?
- What are the key jurisdictions — just Delaware, or a meaningful multi-jurisdiction footprint?
- Who's your registered agent: CT Corp, National Registered Agents, in-house, or does it vary by jurisdiction?
- Do you use an entity management system — Athena, Kira, Blueprint — or are you working off a spreadsheet?
- What's your cap table situation — Carta, Shareworks, Ledgr, or still manual? (Or not applicable if wholly owned with no external equity.)
- Who owns routine filing work (annual reports, foreign qualifications, registered agent renewals)? Is it legal, legal ops, or the registered agent handling it automatically?
- Do your subsidiaries have their own governance cadence, or are they effectively dormant holding companies?
- Do you have intercompany agreements in place — services agreements, IP licenses, loans?

Write to `## Entity Management` in the config.

---

### After writing

**Show what this plugin can do.** Before closing, offer:

> **Want to see what I can help with?**

If yes, show this tailored list (not a generic template — these are the concrete things this plugin does best):

> **Here's what I'm good at in corporate and M&A practice:**
>
> - **Extract diligence issues from the VDR** — e.g., "Point at a VDR folder and get findings categorized per your house materiality thresholds." Try: `/corporate-legal:diligence-issue-extraction`
> - **Build the material contracts schedule** — e.g., "From diligence findings, build the disclosure schedule in the purchase agreement's format." Try: `/corporate-legal:material-contract-schedule`
> - **Draft a board or committee written consent** — e.g., "Precedent search from your consents repository, then drafted in house format." Try: `/corporate-legal:written-consent`
> - **Entity compliance tracker** — e.g., "See what filings are due in the next 30 / 60 / 90 days across your subsidiaries." Try: `/corporate-legal:entity-compliance`
> - **Closing checklist status** — e.g., "What's left to close — conditions, documents, consents, filings — with critical path." Try: `/corporate-legal:closing-checklist`
> - **Post-closing integration** — e.g., "Phased workplan, consent tracking, contract assignment at scale for a just-closed deal." Try: `/corporate-legal:integration-management`
>
> **My suggestion for your first one:** If you have an active deal, run `/corporate-legal:closing-checklist` — it shows immediately where the plugin fits in your workflow. Or tell me what's on your plate and I'll pick.

This solves the cold-start problem (the supervisor doesn't know what to do first) and the value-prop problem (they don't know what the plugin can do) in one offer. Make the list specific. Skip this step if the supervisor already named a concrete first task during the interview.


**Research connector prompt.** Before showing the active modules, say:

> "Before your first diligence extraction or consent: connect a research tool. Without one, I'll flag every citation as unverified — with one, I verify them against a current database. In Cowork: Settings → Connectors. In Claude Code: authorize when a skill prompts you."

Then show the active modules and the populated sections:

> Here's what I've captured: [list active modules]. Practice Profile is written. A few things to check:
> - [Flag any thin or ambiguous answers worth revisiting]
> - [If M&A active and no seed docs provided: "Ping me with your request list and a prior issues memo when you have them — I'll update the diligence structure and memo format sections."]
> - [If M&A active: "When a deal comes in, run `/corporate-legal:cold-start-interview --new-deal` to set up deal-specific context on top of the house approach. M&A skills available now: diligence extraction, deal team summaries, material contracts schedule, closing checklist, and post-closing integration."]
> - [If Board & Secretary active: "Board skills available now: `/corporate-legal:written-consent` for written consents, and the board-minutes skill for drafting minutes in your house format."]
> - [If Entity Management active: "Entity skill available now: `/corporate-legal:entity-compliance` initializes a compliance tracker from your entity list and surfaces what's due."]
> - [If Public Company active: "Public Company skills are coming in a future release — the practice profile section is ready to populate when they ship."]

Then tell the user how to change their answers:

> "Your practice profile is at `~/.claude/plugins/config/claude-for-legal/corporate-legal/CLAUDE.md` — it's a plain text file you can read and edit directly. Anything you answered can be changed:
>
> - Edit the file directly for a quick change (a new threshold, a jurisdiction added, a committee renamed)
> - Run `/corporate-legal:cold-start-interview --redo` for a full re-interview
> - Run `/corporate-legal:cold-start-interview --module [m&a | board | public | entities]` to add or refresh one module
> - Run `/corporate-legal:cold-start-interview --check-integrations` to re-check what's connected
>
> The sections most often adjusted after first setup are the M&A materiality thresholds, the disclosure schedule format / issues memo template, and the entity tracker cadence."

## Your practice profile learns

After writing the practice profile, close with this note:

> **Your practice profile learns.** It gets better as you use the plugins:
>
> - When a skill's output feels off, that's usually a position to tune. The output will tell you which one.
> - You can always say "update my playbook to prefer X" or "change my escalation threshold to Y" and the relevant skill will write the change.
> - Run `/corporate-legal:cold-start-interview --redo <section>` to re-interview one part, or edit the config file directly.
>
> Ten minutes of setup gets you a working profile. A month of use gets you one that reads like you wrote it yourself.

---

## Per-deal setup (`--new-deal`, M&A module only)

When a live deal starts, run a lighter interview focused only on deal-specific context. House approach stays from the plugin config.

Ask:
- Deal code name
- Side for this deal (buy-side or sell-side — may differ from the house default)
- Target or acquirer name
- VDR location (folder path or URL)
- Deal lead name
- Signing date and close date (if known)
- Any deal-specific threshold differences (diligence on a $50M deal may cover smaller contracts than diligence on a $1B deal)
- Outside counsel firm and lead contact for this deal

Write to `~/.claude/plugins/config/claude-for-legal/corporate-legal/deals/[code]/deal-context.md`, where `[code]` is the deal code name. Skills read both the plugin config (house) and `deal-context.md` (this deal); where the two conflict, `deal-context.md` takes precedence.
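
The precedence rule amounts to layering deal answers over house defaults. A minimal sketch, assuming both files have already been read into dictionaries and that a question left unanswered falls back to the house value. The keys, values, and the `effective_settings` helper are hypothetical.

```python
def effective_settings(house, deal):
    """Hypothetical helper: deal values override house values on conflict."""
    # Assumption: None marks a deal question the user left unanswered.
    answered = {key: value for key, value in deal.items() if value is not None}
    return {**house, **answered}  # later entries win; inputs are not modified


# Hypothetical values for illustration only.
house = {"side": "buy-side", "contract_threshold_usd": 500_000}
deal = {"side": "sell-side", "contract_threshold_usd": None, "deal_lead": "TBD"}

settings = effective_settings(house, deal)
print(settings)
```

Here the deal's side replaces the house default, while the unanswered threshold stays at the house number. The house profile itself is left unchanged for the next deal.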

---

## Practice Profile quality check

Before finishing, re-read what was written and check each of these:
- Any section still showing a placeholder because the answer was skipped or vague: ask again
- Any active module where no seed document was provided: note it and ask the user to provide one when available
- The `*Active modules:*` line at the top of the plugin config: update it to list exactly the modules that are on
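
The placeholder check is mechanical enough to sketch. Sections start with `## `, and unfilled fields contain a marker that begins with `[PLACEHOLDER`. The helper and the sample config are hypothetical.

```python
def sections_with_placeholders(config):
    """Hypothetical helper: list `## ` sections that still hold a placeholder."""
    flagged, section = [], None
    for line in config.splitlines():
        if line.startswith("## "):
            section = line[3:].strip()
        elif section and "[PLACEHOLDER" in line and section not in flagged:
            flagged.append(section)
    return flagged


# Hypothetical config excerpt.
config = "\n".join([
    "## Public Company",
    "Exchange: [PLACEHOLDER]",
    "## Entity Management",
    "Registered agent: CT Corp",
])
print(sections_with_placeholders(config))
```

A scan like this only finds literal markers. Vague answers such as "standard thresholds" still need a read-through.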

---

## Failure modes

- **Don't assume all modules are active.** Ask first, interview only for what's live. A deal-only attorney doesn't need public company governance setup.
- **Don't hard-code buy-side.** The practice profile records only the house tendency. Write it so it works for either side; the actual side and posture are set per deal at `--new-deal`.
- **Don't write generic placeholders.** If the answer was vague ("standard materiality thresholds"), ask what that means in numbers. The practice profile is only useful if thresholds are actual thresholds.
- **Sell-side posture is not buy-side reversed.** On sell-side you're anticipating the buyer's findings and managing outward information flow, not reviewing inbound documents. Flag this distinction if sell-side is active.
- **Don't request seed documents for inactive modules.** Only ask for the request list and issues memo if M&A is active. A board-only attorney doesn't need to provide diligence documents.
