---
name: customize
description: >
  Guided customization of your corporate practice profile — change one thing
  without re-running the whole cold-start interview. Adjust risk posture,
  escalation contacts, active modules (M&A / Board / Public Company / Entity
  Management), materiality thresholds, disclosure schedule format, consent
  precedents, or matter workspace paths. Use when the user says "change my
  [thing]", "update my profile", "edit my config", or "customize".
argument-hint: "[section name, or describe what you want to change]"
---

# /customize

## When this runs

The user typed `/corporate-legal:customize`. They want to change something
in their practice profile — a risk posture, an escalation contact, a module
toggle, an output format — without re-running the whole cold-start interview
and without hand-editing YAML.

## What to do

1. **Read the config.** Read
   `~/.claude/plugins/config/claude-for-legal/corporate-legal/CLAUDE.md`
   (and `~/.claude/plugins/config/claude-for-legal/company-profile.md` one
   level up). If the plugin config does not exist or still contains
   `[PLACEHOLDER]` values, say the following and stop:

   > You haven't run setup yet. Run `/corporate-legal:cold-start-interview`
   > first — customize is for adjusting a profile you already have.

2. **Show the customizable map.** List what's in the profile, grouped, with a
   one-line summary of each group's current values:

   - **Company / who you are** — name, industry, jurisdictions, stage, public
     vs. private, practice setting *(shared across all 12 plugins — changes
     flow through `company-profile.md`)*
   - **Active modules** — which of M&A, Board & Secretary, Public Company,
     Entity Management are on. Turning a module on/off changes which skills
     prompt for setup.
   - **Risk posture** — conservative / middle / aggressive, what each means
     for diligence materiality and disclosure schedule scope
   - **People** — deal team, board secretary, entity management owner,
     escalation chain
   - **M&A module** — materiality thresholds (contract value, headcount,
     revenue), trusted data room platforms, AI bulk-review trust level
     (Luminance / Kira), deal-team briefing cadence
   - **Board & Secretary module** — house consent format, signatory
     preferences, committee structure
   - **Public Company module** — reporting calendar, disclosure controls,
     10-K/10-Q review timing
   - **Entity Management module** — entity table, registered agent, filing
     jurisdictions, annual report calendar
   - **Workflow** — matter workspaces (deal rooms), closing checklist
     location, VDR watcher cadence
   - **Integrations** — Box / Intralinks / Datasite / CT Corp / Slack status,
     fallbacks

3. **Ask what they want to change.**

   > What would you like to adjust? Pick a section, or describe the change in
   > your own words.

4. **Make the change.** Show the current value, ask for the new value, explain
   what changes downstream, get confirmation, then write it to the config.

   Examples:
   - *Materiality threshold $250K → $500K:* "`/diligence-issue-extraction`
     and `/material-contract-schedule` will now treat $500K as the cutoff.
     Existing findings stay as logged; re-run if you want the new threshold
     applied retroactively."
   - *Turning on the Public Company module:* "I'll prompt you for reporting
     calendar and disclosure controls next time you run anything in that
     area."
   - *AI bulk-review trust "check every row" → "spot-check 10%":*
     "`/ai-tool-handoff` will QA a 10% sample rather than every extraction."

5. **For shared-profile changes** (company name, industry, jurisdictions,
   stage, public vs. private, practice setting): write to
   `~/.claude/plugins/config/claude-for-legal/company-profile.md` rather than
   the plugin config, and note:

   > This change affects all 12 plugins — any plugin that reads your
   > jurisdiction footprint now sees [new value].

6. **Close.**

   > Done. Your next output will reflect the change. Anything else? You can
   > run `/corporate-legal:customize` anytime.
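
Two decisions in the steps above are mechanical: whether setup has been run
(step 1) and which file a change belongs in (steps 4 and 5). A minimal sketch
follows, using a plain substring match on `[PLACEHOLDER`, which catches both
`[PLACEHOLDER]` and the `[PLACEHOLDER — ...]` form in the profile template. The
paths come from step 1 and the shared field names from the Company group in
step 2; the function and constant names are hypothetical, not part of the
plugin.

```python
from pathlib import Path

# Config root from step 1.
DEFAULT_ROOT = Path.home() / ".claude" / "plugins" / "config" / "claude-for-legal"

# Hypothetical lookup keys for the fields shared across all plugins.
SHARED_FIELDS = {
    "company name",
    "industry",
    "jurisdictions",
    "stage",
    "public vs. private",
    "practice setting",
}


def plugin_config(root: Path = DEFAULT_ROOT) -> Path:
    """Hypothetical helper: path to this plugin's own config file."""
    return root / "corporate-legal" / "CLAUDE.md"


def setup_complete(root: Path = DEFAULT_ROOT) -> bool:
    """Hypothetical helper: True if the config exists and has no placeholders."""
    config = plugin_config(root)
    if not config.is_file():
        return False
    # Unfilled values appear as "[PLACEHOLDER]" or "[PLACEHOLDER — ...]".
    return "[PLACEHOLDER" not in config.read_text(encoding="utf-8")


def target_file(field: str, root: Path = DEFAULT_ROOT) -> Path:
    """Hypothetical helper: the file a change to `field` should be written to."""
    if field.strip().lower() in SHARED_FIELDS:
        return root / "company-profile.md"
    return plugin_config(root)
```

With these helpers, a change to "jurisdictions" lands in
`company-profile.md`, while a change to "materiality thresholds" stays in the
plugin's `CLAUDE.md`.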

## Guardrails

- **Never delete a section.** If the user wants to "remove" something, set it
  to `[Not configured]` and explain what that means for the plugin's behavior.
- **Flag internal inconsistency.** If the change would make the profile
  inconsistent (e.g., Public Company module off + "SEC counsel" in
  escalation; or aggressive risk posture + $25K materiality threshold), flag
  the tension before writing the change.
- **Flag guardrail degradation.** The `[review]` flag, source attribution
  tags on retrieved documents, and `[verify]` tags on cited authorities are
  load-bearing. Explain the trade-off before removing any of them.
- **One change at a time.** Don't re-ask the whole interview.
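
The never-delete, one-change, and inconsistency rules can be sketched as checks
on a proposed profile. This is an illustration only, assuming the profile has
been parsed into a dict. The key names and helper functions are hypothetical;
only the two example tensions are covered.

```python
NOT_CONFIGURED = "[Not configured]"

# The $25K materiality threshold from the guardrail example above.
EXAMPLE_THRESHOLD_USD = 25_000


def apply_change(profile: dict, key: str, value=None) -> dict:
    """Hypothetical helper: return a copy with exactly one key changed.

    A value of None means "remove", which sets the marker instead of deleting.
    """
    updated = dict(profile)
    updated[key] = NOT_CONFIGURED if value is None else value
    return updated


def find_tensions(profile: dict) -> list:
    """Hypothetical helper: list inconsistencies to raise with the user."""
    tensions = []

    # Hypothetical keys; the real profile layout may differ.
    modules = profile.get("active_modules", [])
    escalation = profile.get("escalation", [])
    threshold = profile.get("materiality_usd")

    if "Public Company" not in modules and "SEC counsel" in escalation:
        tensions.append("Public Company module is off, but SEC counsel is in escalation.")

    # Skip the comparison when the threshold is missing or [Not configured].
    if (
        profile.get("risk_posture") == "aggressive"
        and isinstance(threshold, int)
        and threshold == EXAMPLE_THRESHOLD_USD
    ):
        tensions.append("Aggressive risk posture paired with a $25K materiality threshold.")

    return tensions
```

Returning a copy leaves the original profile intact, so the current and
proposed values can be shown side by side and nothing is written until the user
confirms.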
