---
name: deal-team-summary
description: >
  Aggregate diligence findings into a deal team briefing at the right altitude
  for the audience — exec summary for leadership, working summary for the team.
  Use when the user says "brief the deal team", "what's the state of diligence",
  "summarize findings for [audience]", "deal update", or on the briefing cadence.
---

# Deal Team Summary

## Matter context

Check `## Matter workspaces` in the practice-level CLAUDE.md. If `Enabled` is `✗` (the default for in-house users), skip the rest of this paragraph: skills use practice-level context and the matter machinery is invisible. If it is enabled and no matter is active, ask: "Which matter is this for? Run `/corporate-legal:matter-workspace switch <slug>` or say `practice-level`." Once a matter is active, load its `matter.md` for matter-specific context and overrides. Write outputs to the matter folder at `~/.claude/plugins/config/claude-for-legal/corporate-legal/matters/<matter-slug>/`. Never read another matter's files unless `Cross-matter context` is `on`.
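
The matter check reduces to three branches plus one access rule. A minimal sketch, assuming the `Enabled` and `Cross-matter context` settings have already been read into booleans; the function names and the mode strings are hypothetical, and only the folder path comes from this skill.

```python
import os
from pathlib import Path
from typing import Optional, Tuple

MATTERS_ROOT = Path(os.path.expanduser(
    "~/.claude/plugins/config/claude-for-legal/corporate-legal/matters"
))


def resolve_context(enabled: bool, active_slug: Optional[str]) -> Tuple[str, Optional[Path]]:
    """Hypothetical helper: return (mode, matter output folder or None)."""
    if not enabled:
        return "practice-level", None  # matter machinery stays invisible
    if active_slug is None:
        return "ask", None  # prompt the user to pick a matter or say practice-level
    return "matter", MATTERS_ROOT / active_slug


def may_read(target_slug: str, active_slug: str, cross_matter_on: bool) -> bool:
    """Hypothetical helper: another matter's files are off limits unless the setting is on."""
    return target_slug == active_slug or cross_matter_on
```

If the user answers the prompt with `practice-level`, a caller would proceed as in the first branch.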

---

## Purpose

The deal lead doesn't read 200 findings. They read three things: what's material, what changed since the last brief, and what needs a decision. This skill compresses the diligence output to the right level of detail for the reader.

## Load context

- `~/.claude/plugins/config/claude-for-legal/corporate-legal/CLAUDE.md` → Deal team briefing (cadence, format, what the business reads)
- `~/.claude/plugins/config/claude-for-legal/corporate-legal/deals/[code]/deal-context.md` → deal lead, timeline
- Current findings from diligence-issue-extraction output

## Audience tiers

Follow `~/.claude/plugins/config/claude-for-legal/corporate-legal/CLAUDE.md` for what the business reads vs. what's for the file. Default tiers:

| Audience | Gets | Doesn't get |
|---|---|---|
| **Board / exec sponsor** | Top 3-5 material issues, price/structure impact, decision items | Category detail, green findings, process |
| **Deal lead** | All reds, all yellows, progress, decision items, next steps | Green finding detail |
| **Working team** | Everything — full findings, status by category, gaps | Nothing withheld |

If the tier isn't obvious from the request, ask which one applies.
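
As far as findings go, the tier table behaves like a filter. A rough sketch, assuming each finding arrives with a severity color and a `material` flag already set at extraction time; the `Finding` fields, the tier keys, and ranking by severity are assumptions for illustration, not the house format.

```python
from dataclasses import dataclass
from typing import List


@dataclass(frozen=True)
class Finding:
    """Hypothetical record; real findings follow the house format."""
    title: str
    severity: str   # "red", "yellow", or "green"
    material: bool  # call made at extraction time, only reported here


SEVERITY_ORDER = {"red": 0, "yellow": 1, "green": 2}
EXEC_CAP = 5  # upper end of "top 3-5"


def findings_for(tier: str, findings: List[Finding]) -> List[Finding]:
    """Return the findings a tier sees, most severe first (tier keys are assumed)."""
    # sorted() is stable, so ties keep their extraction order.
    ordered = sorted(findings, key=lambda f: SEVERITY_ORDER[f.severity])
    if tier == "exec":
        # Material, non-green, capped. Severity as the ranking is an assumption.
        return [f for f in ordered if f.material and f.severity != "green"][:EXEC_CAP]
    if tier == "deal_lead":
        return [f for f in ordered if f.severity != "green"]
    if tier == "working":
        return ordered  # nothing withheld
    raise ValueError(f"unknown tier {tier!r}: ask which tier applies")
```

The exec cap cuts anything past the fifth item, so when more than five findings are material it is probably worth flagging what was left out instead of relying on the sort order.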

## The summary

### Exec tier

```markdown
[WORK-PRODUCT HEADER — per plugin config ## Outputs — differs by role; see `## Who's using this`]

> This brief aggregates privileged diligence findings and inherits the sources' privilege and confidentiality status. Distribution beyond the privilege circle (including to broader business teams) can waive privilege — confirm the distribution list matches the privilege circle before sending.

# [Deal code] — Diligence Brief — [date]

**Status:** [On track / Issues identified / Material findings]
**Coverage:** [X]% of VDR reviewed

## Material findings

[3-5 max. One paragraph each. What it is, why it matters to the deal, what
we're doing about it.]

## Decisions needed

- [ ] [Specific decision — price adjustment, indemnity ask, walk-away trigger]
  — [who decides] — [by when]

## Since last brief

[What changed. New findings, findings resolved, coverage progress.]
```

### Deal lead tier

Everything in the exec tier brief, plus:

```markdown
## All open issues by category

### 🔴 Red
[Finding title + one-line — link to full finding for detail]

### 🟡 Yellow
[same]

## Progress

| Category | Docs reviewed | Coverage | Reds | Yellows | Status |
|---|---|---|---|---|---|
| [name] | [N/M] | [%] | [N] | [N] | [Complete / In progress / Blocked] |

## Gaps and follow-ups

- [Supplemental request items outstanding]
- [Questions to management]

## Next 72 hours

[What's getting reviewed, what briefings are scheduled]
```
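
The Progress table and the headline coverage figure can come from the same counts. One way to compute them, as a sketch: the `Category` fields, the rounding rule, the status rule, and the sample numbers are all assumptions, and coverage is taken to mean documents reviewed over documents in the VDR.

```python
from dataclasses import dataclass
from typing import List


@dataclass(frozen=True)
class Category:
    """Hypothetical per-category counts."""
    name: str
    reviewed: int
    total: int
    reds: int
    yellows: int
    blocked: bool = False


def pct(reviewed: int, total: int) -> str:
    # Assumption: round down so an unfinished review never prints as 100%.
    return f"{100 * reviewed // total}%" if total else "n/a"


def progress_row(c: Category) -> str:
    """Render one row of the Progress table."""
    if c.blocked:
        status = "Blocked"
    elif c.total > 0 and c.reviewed >= c.total:
        status = "Complete"
    else:
        status = "In progress"  # includes categories with no documents yet
    return (f"| {c.name} | {c.reviewed}/{c.total} | {pct(c.reviewed, c.total)} "
            f"| {c.reds} | {c.yellows} | {status} |")


def overall_coverage(categories: List[Category]) -> str:
    """Pool the document counts instead of averaging per-category percentages."""
    return pct(sum(c.reviewed for c in categories), sum(c.total for c in categories))


# Made-up counts, for illustration only.
sample = [Category("Contracts", 90, 100, 2, 5), Category("IP", 5, 50, 0, 1, blocked=True)]
print(progress_row(sample[0]))   # | Contracts | 90/100 | 90% | 2 | 5 | In progress |
print(overall_coverage(sample))  # 63%
```

Pooling matters when categories differ in size: the sample's 90% and 10% average to 50%, while 95 of 150 documents is 63%.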

### Working team tier

Full finding detail. Same structure as the deal lead tier, but every finding gets its full house-format block, not a one-liner.

## Deltas

If this is a recurring brief (per the cadence in `~/.claude/plugins/config/claude-for-legal/corporate-legal/CLAUDE.md`), lead with what changed:

- New findings since the last brief
- Findings upgraded/downgraded in severity
- Findings resolved (consent obtained, issue clarified away)
- Coverage movement

Deal leads care more about movement than state. "Still 12 yellows" is less useful than "2 new yellows, 3 resolved."
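
The finding deltas amount to a diff between two snapshots. A minimal sketch, assuming each brief keeps a map of stable finding IDs to severity for its open findings; the IDs, the function name, and treating a finding that leaves the open list as resolved are assumptions.

```python
from typing import Dict, List

SEVERITY_RANK = {"green": 0, "yellow": 1, "red": 2}


def diff_briefs(previous: Dict[str, str], current: Dict[str, str]) -> Dict[str, List[str]]:
    """Hypothetical helper: compare two {finding_id: severity} snapshots of open findings."""
    carried = sorted(previous.keys() & current.keys())  # open in both briefs
    return {
        "new": sorted(current.keys() - previous.keys()),
        "upgraded": [f for f in carried
                     if SEVERITY_RANK[current[f]] > SEVERITY_RANK[previous[f]]],
        "downgraded": [f for f in carried
                       if SEVERITY_RANK[current[f]] < SEVERITY_RANK[previous[f]]],
        # Assumption: absent from the open list means resolved.
        "resolved": sorted(previous.keys() - current.keys()),
    }


# Made-up finding IDs, for illustration only.
last_brief = {"F1": "yellow", "F2": "yellow", "F3": "red"}
this_brief = {"F1": "red", "F3": "yellow", "F4": "yellow"}
print(diff_briefs(last_brief, this_brief))
# {'new': ['F4'], 'upgraded': ['F1'], 'downgraded': ['F3'], 'resolved': ['F2']}
```

Both sample snapshots hold one red and two yellows, so the totals alone would show no movement. A finding can also drop off the list by mistake, so each "resolved" entry likely needs its reason (consent obtained, issue clarified away) confirmed before it goes in the brief.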

## Handoffs

- **From diligence-issue-extraction:** This skill reads the accumulated findings.
- **To closing-checklist:** Any "decision needed" items that resolve into closing conditions go on the checklist.

## Close with the next-steps decision tree

End with the next-steps decision tree per CLAUDE.md `## Outputs`. Customize the options to what this skill just produced — the five default branches (draft the X, escalate, get more facts, watch and wait, something else) are a starting point, not a lock-in. The tree is the output; the lawyer picks.

## What this skill does not do

- It doesn't make the materiality call — it reports the calls that were made at extraction time.
- It doesn't decide what the deal team does about a finding — it surfaces the decision.
- It doesn't distribute the brief; it drafts it, and a human sends it.
