---
name: diligence-issue-extraction
description: >
  Read VDR documents and extract issues per house categories and materiality
  thresholds, producing findings in house memo format. Use when the user says
  "review the data room", "extract issues from [folder]", "diligence review",
  "what's in the VDR", or points at VDR documents.
argument-hint: "[VDR folder path or category name]"
---

# /diligence-issue-extraction

1. Load `~/.claude/plugins/config/claude-for-legal/corporate-legal/CLAUDE.md` and `~/.claude/plugins/config/claude-for-legal/corporate-legal/deals/[code]/deal-context.md`.
2. Follow the workflow below.
3. Check `ai-tool-handoff`. If the category calls for bulk review and a tool is configured, hand off first.
4. Apply the materiality filter, read the documents that pass it, and extract issues per category.
5. Write findings in house memo format. Hand off consents and other pre-closing actions to the closing checklist.

---

## Matter context

Check `## Matter workspaces` in the practice-level CLAUDE.md. If `Enabled` is `✗` (the default for in-house users), skip the rest of this paragraph: skills use practice-level context and the matter machinery is invisible. If it is enabled and there is no active matter, ask: "Which matter is this for? Run `/corporate-legal:matter-workspace switch <slug>` or say `practice-level`." Load the active matter's `matter.md` for matter-specific context and overrides. Write outputs to the matter folder at `~/.claude/plugins/config/claude-for-legal/corporate-legal/matters/<matter-slug>/`. Never read another matter's files unless `Cross-matter context` is `on`.
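
These routing rules can be sketched as three small checks. This is a minimal sketch, assuming the settings have already been parsed out of CLAUDE.md. The `Workspace` class, its fields, the function names, the returned labels, and the slugs are all hypothetical; only the folder path comes from this skill.

```python
from dataclasses import dataclass
from pathlib import Path
from typing import Optional

# Path from this skill; call .expanduser() before touching the filesystem.
PLUGIN_ROOT = Path("~/.claude/plugins/config/claude-for-legal/corporate-legal")


@dataclass
class Workspace:
    """Hypothetical view of the `## Matter workspaces` settings."""
    enabled: bool
    cross_matter: bool = False
    active_slug: Optional[str] = None
    user_chose_practice_level: bool = False


def next_action(ws: Workspace) -> str:
    """Decide which context to use (the labels are hypothetical)."""
    if not ws.enabled or ws.user_chose_practice_level:
        return "practice-level"
    if ws.active_slug is None:
        return "ask-which-matter"
    return "load-matter"


def output_dir(ws: Workspace) -> Path:
    """Return the folder where the active matter's outputs are written."""
    if next_action(ws) != "load-matter":
        raise ValueError("no active matter")
    return PLUGIN_ROOT / "matters" / ws.active_slug


def may_read(ws: Workspace, slug: str) -> bool:
    """Allow the active matter; allow others only with cross-matter context on."""
    # Assumption: with workspaces disabled, no matter folder is read at all.
    return ws.enabled and (slug == ws.active_slug or ws.cross_matter)


ws = Workspace(enabled=True, active_slug="matter-a")  # hypothetical slug
```

The read check denies by default, so a second matter's files stay closed until someone turns the setting on.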

---

## Purpose

The virtual data room (VDR) has 2,000 documents. Somewhere in there are the 30 that matter for the deal. This skill reads documents against the diligence categories and materiality thresholds from `~/.claude/plugins/config/claude-for-legal/corporate-legal/CLAUDE.md`, extracts issues, and writes them up in house memo format.

## Load context

- `~/.claude/plugins/config/claude-for-legal/corporate-legal/CLAUDE.md` → Diligence structure (categories, materiality thresholds)
- `~/.claude/plugins/config/claude-for-legal/corporate-legal/CLAUDE.md` → Issues memo format (how findings are stated)
- `~/.claude/plugins/config/claude-for-legal/corporate-legal/deals/[code]/deal-context.md` → deal-specific thresholds, VDR location

If `deal-context.md` doesn't exist, ask which deal this is for.

## Workflow

### Step 1: Inventory the VDR

If a VDR MCP connector (Box/Intralinks/Datasite) is connected, pull the index. Map VDR folders to diligence request list categories. Note the gaps: request list categories with no corresponding VDR content.

```markdown
## VDR Inventory: [Deal code]

| Request category | VDR folder | Docs | Status |
|---|---|---|---|
| Corporate & Organizational | /01-Corporate | 45 | Reviewed |
| Material Contracts | /02-Contracts | 312 | In progress |
| IP | /03-IP | 89 | Not started |
| [etc.] | | | |

**Gaps:** [Request categories with no VDR content — follow-up request needed]
```
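
The counts and the gaps line fall out of one pass over the index. A minimal sketch, assuming the index arrives as a flat list of paths and that each top-level folder maps to one request category. The `inventory` function, the folder mapping, and the filenames are hypothetical, and no VDR connector API is shown.

```python
from collections import Counter


def inventory(index, folder_to_category, request_categories):
    """Return (docs per category, empty categories, unmapped folders)."""
    counts = Counter()
    unmapped = set()
    for path in index:
        # Assumption: the top-level folder determines the category.
        top = "/" + path.strip("/").split("/")[0]
        category = folder_to_category.get(top)
        if category is None:
            unmapped.add(top)
        else:
            counts[category] += 1
    # A gap is a requested category with no documents behind it.
    gaps = [c for c in request_categories if counts[c] == 0]
    return counts, gaps, sorted(unmapped)


# Hypothetical sample data.
index = [
    "/01-Corporate/charter.pdf",
    "/02-Contracts/msa.pdf",
    "/02-Contracts/amendment-1.pdf",
    "/99-Misc/notes.pdf",
]
mapping = {
    "/01-Corporate": "Corporate & Organizational",
    "/02-Contracts": "Material Contracts",
    "/03-IP": "IP",
}
requested = ["Corporate & Organizational", "Material Contracts", "IP", "Employment"]

counts, gaps, unmapped = inventory(index, mapping, requested)
print(gaps)      # ['IP', 'Employment']
print(unmapped)  # ['/99-Misc']
```

Unmapped folders are returned separately because one of them may hold the documents that would close a gap, which is worth checking before a follow-up request goes out.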

### Step 2: Apply materiality filter

Apply the thresholds in `~/.claude/plugins/config/claude-for-legal/corporate-legal/CLAUDE.md` and `deal-context.md`. If the threshold limits review to contracts >$X, don't review everything.

For contracts specifically, sort by stated value (if it appears in the filename or metadata) or by counterparty significance. Review top-down until you hit the threshold or exhaust the category.
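
One way to run that top-down pass, as a sketch under three assumptions: a deal-specific threshold overrides the house one, contracts up to 10% below the threshold count as close cases for a human, and contracts with no stated value are reviewed when the counterparty is significant and otherwise go to a human. The `Contract` class, `triage`, the 10% band, and all dollar figures are hypothetical.

```python
from dataclasses import dataclass
from typing import Optional


@dataclass
class Contract:
    """Hypothetical record built from VDR filename or metadata."""
    name: str
    value: Optional[float] = None  # None when no value is stated
    key_counterparty: bool = False


def triage(contracts, house_threshold, deal_threshold=None, band=0.10):
    """Return (names to review, names a human must decide on)."""
    # Assumption: the deal-context threshold wins when present.
    threshold = house_threshold if deal_threshold is None else deal_threshold
    floor = threshold * (1 - band)  # assumption: width of the close-call band
    review, ask_human = [], []

    valued = [c for c in contracts if c.value is not None]
    for c in sorted(valued, key=lambda c: c.value, reverse=True):
        if c.value > threshold:
            review.append(c.name)
        elif c.value >= floor:
            ask_human.append(c.name)
        else:
            break  # sorted descending, so the rest are also below the floor

    # No stated value: fall back to counterparty significance.
    for c in contracts:
        if c.value is None:
            (review if c.key_counterparty else ask_human).append(c.name)
    return review, ask_human


# Hypothetical sample data.
contracts = [
    Contract("small-vendor", 100_000),
    Contract("large-customer", 2_000_000),
    Contract("near-threshold", 480_000),
    Contract("side-letter", key_counterparty=True),
    Contract("unpriced-nda"),
]
review, ask_human = triage(contracts, house_threshold=1_000_000, deal_threshold=500_000)
print(review)     # ['large-customer', 'side-letter']
print(ask_human)  # ['near-threshold', 'unpriced-nda']
```

A contract with no stated value is never dropped silently here, since a missing number says nothing about whether the contract matters.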

### Step 3: Extract issues

For each document read, check against the standard diligence concerns for its category:

**Material contracts — standard extraction set:**
- Change of control provision (triggered by this deal? consent required?)
- Assignment restriction (can the contract move to buyer?)
- Exclusivity / non-compete (restricts buyer's business?)
- MFN (most favored nation — pricing constraints)
- Termination rights (can counterparty walk because of the deal?)
- Unusual indemnities or liability exposure

**Corporate — standard extraction set:**
- Cap table accuracy, outstanding options/warrants
- Board consent requirements for the transaction
- Stockholder agreement restrictions (drag-along, tag-along, right of first refusal)
- Subsidiary structure and intercompany arrangements

**IP — standard extraction set:**
- Ownership chain (assignments from founders/employees in place?)
- Open source in the product (copyleft risk)
- Key IP licensed vs. owned
- Pending or threatened IP litigation

**Employment — standard extraction set:**
- Change-of-control severance triggers (parachute cost)
- Key employee retention risk
- Pending employment litigation
- Classification risk (contractors who look like employees)

**Litigation — standard extraction set:**
- Pending matters and reserves
- Threatened claims
- Regulatory inquiries
- Pattern litigation (consumer class actions, etc.)
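
The extraction sets work as per-document checklists, and the useful distinction is "checked, nothing found" versus "never checked." A minimal sketch of tracking that, assuming reviewer notes are kept as a dict in which `None` means checked and clear. The short keys abbreviate the bullets above; `unchecked`, `issues`, and the sample notes are hypothetical.

```python
# Keys are hypothetical abbreviations of the standard extraction sets.
EXTRACTION_SETS = {
    "Material contracts": (
        "change_of_control", "assignment", "exclusivity",
        "mfn", "termination", "indemnity",
    ),
    "Corporate": ("cap_table", "board_consent", "stockholder_agreement", "subsidiaries"),
    "IP": ("ownership_chain", "open_source", "licensed_vs_owned", "ip_litigation"),
    "Employment": ("coc_severance", "retention", "employment_litigation", "classification"),
    "Litigation": ("pending", "threatened", "regulatory", "pattern"),
}


def unchecked(category, notes):
    """Return concerns in the category's set that have no note at all."""
    return [item for item in EXTRACTION_SETS[category] if item not in notes]


def issues(notes):
    """Return concerns that were checked and produced something to report."""
    # Assumption: None records "checked, nothing found".
    return {item: text for item, text in notes.items() if text is not None}


# Hypothetical notes for one contract.
notes = {
    "change_of_control": "Consent required",
    "assignment": None,
    "exclusivity": None,
    "termination": None,
}
print(unchecked("Material contracts", notes))  # ['mfn', 'indemnity']
print(issues(notes))                           # {'change_of_control': 'Consent required'}
```

Under this convention, a document counts as reviewed only once `unchecked` comes back empty.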

### Step 4: State each finding

> **Source attribution.** Where a finding references a statute, regulation, case, or regulator action (e.g., a change-of-control provision analyzed under an applicable law, an IP ownership gap cited against a specific doctrine, a pending litigation matter with a case citation), tag the citation with where it came from:
>
> - `[Westlaw]`, `[CourtListener]`, or the MCP tool name for citations retrieved from a legal research connector
> - `[web search — verify]` for web-search citations
> - `[model knowledge — verify]` for citations recalled from training data
> - `[user provided]` for citations from the VDR, deal-team memos, or outside-counsel feedback
>
> Document-source citations (VDR path, Bates, filename) retain their native reference. Citations tagged `verify` carry higher fabrication risk and should be checked first. Never strip or collapse the tags.
>
> **When disagreeing with a user's cited statute, quote the text or decline to characterize it.** If the user (or a deal-team note, or a sell-side disclosure) cites a statute for a proposition you don't think is correct, and you don't have the statute text available from a connected research tool or the VDR, do not invent a description of what the statute says. Say instead: "That section doesn't match what I'd expect a [bulk-sales notice / successor-liability / whatever] requirement to say — I'd need to pull the actual text to tell you what it actually covers. `[statute unretrieved — verify]`" Then either (a) retrieve the text via the configured research tool and quote it, (b) ask the user to paste the text, or (c) flag for outside counsel. A confident wrong description of a real statute is worse than "I don't know" — a deal-team memo citing a fabricated subchapter is harder to un-believe than a gap. Applies in every skill that characterizes a statute, not just issue extraction.
>
> **No silent supplement.** If a research query to the configured legal research tool returns few or no results for a legal basis the finding needs (e.g., the rule governing a change-of-control consent requirement, an IP assignment doctrine, an employment classification test), report what was found and stop. Do NOT fill the gap from web search or model knowledge without asking. Say: "The search returned [N] results from [tool]. Coverage appears thin for [rule / doctrine]. Options: (1) broaden the search query, (2) try a different research tool, (3) search the web — results will be tagged `[web search — verify]` and should be checked against a primary source before relying, or (4) flag as unverified and stop. Which would you like?" A lawyer decides whether to accept lower-confidence sources.
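
The tagging and no-silent-supplement rules can be sketched as follows. The tag strings come from this skill. The origin labels, function names, placeholder citations, and the cutoff of 3 results for "few" are hypothetical assumptions.

```python
DASH = "\u2014"  # the dash character used inside the house tags

# Origin labels (the keys) are hypothetical; tag text is from this skill.
TAGS = {
    "web": f"[web search {DASH} verify]",
    "model": f"[model knowledge {DASH} verify]",
    "user": "[user provided]",
}


def tag(citation, origin, tool=None):
    """Append the source tag that matches where the citation came from."""
    if origin == "document":
        return citation  # VDR path, Bates, or filename keeps its native form
    if origin == "connector":
        if not tool:
            raise ValueError("connector citations need the tool name")
        return f"{citation} [{tool}]"
    return f"{citation} {TAGS[origin]}"  # an unknown origin raises KeyError


def verify_first(tagged):
    """Order citations so those tagged `verify` come first (stable sort)."""
    return sorted(tagged, key=lambda c: not c.endswith("verify]"))


def research_gate(n_results, minimum=3):
    """Stop and ask when coverage is thin, instead of switching sources."""
    # Assumption: fewer than `minimum` results counts as "few or no results".
    return "proceed" if n_results >= minimum else "stop-and-ask"


# Placeholder citations, not real authorities.
tagged = [
    tag("Citation A", "connector", tool="Westlaw"),
    tag("Citation B", "web"),
    tag("Citation C", "user"),
]
queue = verify_first(tagged)
```

An unrecognized origin raises instead of passing through untagged, and the gate has no branch that falls back to web search on its own.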

State each finding using the template in `~/.claude/plugins/config/claude-for-legal/corporate-legal/CLAUDE.md`. If the seed memo used this:

```
Issue #N: [Title]
Category: [request list category]
Severity: [level per house scheme]
Documents: [VDR path + doc name]
Finding: [what the document says and why it matters]
Recommendation: [price adjustment / indemnity / consent required / rep & warranty / walk]
```

...then use exactly that. If the seed memo was bullets, write bullets.
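
A minimal sketch of filling the six-line template, assuming that is the house format. The `Finding` class, `render`, the refuse-on-blank check, and the sample finding are hypothetical; a bullet-style seed memo would swap in a different `TEMPLATE`.

```python
from dataclasses import asdict, dataclass

# Field labels mirror the six-line template exactly.
TEMPLATE = (
    "Issue #{number}: {title}\n"
    "Category: {category}\n"
    "Severity: {severity}\n"
    "Documents: {documents}\n"
    "Finding: {finding}\n"
    "Recommendation: {recommendation}"
)


@dataclass
class Finding:
    """Hypothetical record holding one value per template slot."""
    number: int
    title: str
    category: str
    severity: str
    documents: str
    finding: str
    recommendation: str


def render(f: Finding) -> str:
    """Fill the template, refusing to emit a finding with a blank field."""
    fields = asdict(f)
    blank = [name for name, value in fields.items() if value in ("", None)]
    if blank:
        raise ValueError(f"blank fields: {blank}")
    return TEMPLATE.format(**fields)


# Hypothetical sample finding.
memo = render(Finding(
    number=1,
    title="Customer consent on change of control",
    category="Material Contracts",
    severity="Red",
    documents="/02-Contracts/msa.pdf",
    finding="Counterparty consent is required before a change of control.",
    recommendation="consent required",
))
print(memo)
```

Rejecting blanks matters most for `Documents`: a finding with no VDR source can't be traced back and checked.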

**Severity calibration** (if house scheme is R/Y/G):
- 🔴 **Red:** Affects deal value or structure. Change of control requiring major customer consent. Undisclosed material litigation. IP ownership gap.
- 🟡 **Yellow:** Needs attention, solvable. Consent required but likely obtainable. Open source requiring remediation. Employment classification risk.
- 🟢 **Green:** Noted for file. Consistent with reps. No action needed beyond the rep.

### Step 5: Assemble per category

Group findings by request list category. Within category, sort by severity.

```markdown
[WORK-PRODUCT HEADER — per plugin config ## Outputs — differs by role; see `## Who's using this`]

> This output is derived from VDR materials that are privileged, confidential, or both. It inherits the source's privilege and confidentiality status — distribution beyond the privilege circle can waive privilege. Store with the matter's privileged files and make distribution decisions deliberately.

# Diligence Issues: [Deal code] — [Category]

**Documents reviewed:** [N] of [M] in category
**Coverage:** [All | >$X threshold | Top N]
**Findings:** [N]🔴 [N]🟡 [N]🟢

---

### Bottom line

[🔴 N blocking · 🟠 N high · 🟡 N medium] — [the one thing the deal team needs to know]

---

[Each finding in house format]

---

## Gaps

- [Request list item with no responsive document]
- [Document referenced but not in VDR]
```
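
Grouping, severity order, and the `**Findings:**` count line can be sketched together, assuming the R/Y/G scheme. The function names, dict keys, and sample findings are hypothetical; a different house scheme would only change `ICONS`.

```python
from collections import Counter, defaultdict

# Assumption: R/Y/G house scheme, listed most severe first.
ICONS = {"red": "🔴", "yellow": "🟡", "green": "🟢"}
RANK = {severity: i for i, severity in enumerate(ICONS)}


def assemble(findings):
    """Group findings by category and sort each group by severity."""
    grouped = defaultdict(list)
    for f in findings:
        grouped[f["category"]].append(f)
    for items in grouped.values():
        # Rank lookup, since alphabetical order would put green first.
        items.sort(key=lambda f: RANK[f["severity"]])
    return dict(grouped)


def counts_line(items):
    """Build the header count line, including levels with zero findings."""
    counts = Counter(f["severity"] for f in items)
    parts = [f"{counts[severity]}{icon}" for severity, icon in ICONS.items()]
    return "**Findings:** " + " ".join(parts)


# Hypothetical sample findings.
findings = [
    {"id": 1, "category": "IP", "severity": "green"},
    {"id": 2, "category": "Material Contracts", "severity": "yellow"},
    {"id": 3, "category": "IP", "severity": "red"},
]
report = assemble(findings)
print([f["id"] for f in report["IP"]])  # [3, 1]
```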

## Handoffs

- **To ai-tool-handoff:** If Luminance/Kira is in use per `~/.claude/plugins/config/claude-for-legal/corporate-legal/CLAUDE.md`, hand bulk contract review there. This skill handles the nuanced documents (side letters, amendments, anything the AI tool struggles with).
- **To deal-team-summary:** Aggregated findings feed the deal team brief.
- **To material-contract-schedule:** Contract-level extractions feed the disclosure schedule.
- **To closing-checklist:** Any finding that implies a discrete pre-closing action becomes a checklist item. The handoff is not limited to third-party consents. It covers:
  - **Shareholder vote / other closing action:** §280G cleansing votes, required stockholder consents, required board resolutions, appraisal-rights notice periods, conversion mechanics, or any other corporate approval the deal needs to close. Characterize the action, the approval threshold, the statutory or charter source, and the timing constraint.
  - **Regulatory filings and approvals:** HSR, CFIUS, foreign-investment review, and sector-specific approvals flagged during extraction.
  - **Consents from counterparties:** change-of-control, anti-assignment, and MFN-triggering consents.
  - **Releases, terminations, or payoffs:** employment releases tied to change of control, payoff letters, and lien releases.
  - **Escrow / holdback mechanics:** any indemnity escrow, R&W insurance deliverable, or holdback that extraction ties to a specific issue.

  Every finding with a pre-closing action tag should reach closing-checklist, not just the ones labeled "consent." If a finding sits in the gray zone (might need a closing action, might be a post-closing covenant), hand it off with a flag; closing-checklist can drop it if the purchase agreement says otherwise. The risk is asymmetric: an item that is never handed off may not resurface before closing, while an extra item gets removed in review.
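
The closing-checklist rule leans toward handing off. A minimal sketch, assuming each finding carries an `action` label (or `None`) and a `timing` label. Those fields, the label strings, `to_checklist`, and the sample findings are hypothetical.

```python
# Hypothetical labels for the five action types in the handoff list.
CLOSING_ACTIONS = {
    "corporate-approval",
    "regulatory",
    "counterparty-consent",
    "release-or-payoff",
    "escrow-holdback",
}


def to_checklist(findings):
    """Return (finding id, flagged) pairs to pass to closing-checklist."""
    items = []
    for f in findings:
        # Hold back only findings with no action or a clearly post-closing one.
        if f["action"] is None or f["timing"] == "post-closing":
            continue
        # Gray-zone timing or an unfamiliar label still goes, with a flag.
        flagged = f["timing"] != "pre-closing" or f["action"] not in CLOSING_ACTIONS
        items.append((f["id"], flagged))
    return items


# Hypothetical sample findings.
findings = [
    {"id": 1, "action": "counterparty-consent", "timing": "pre-closing"},
    {"id": 2, "action": "release-or-payoff", "timing": "unclear"},
    {"id": 3, "action": None, "timing": "pre-closing"},
    {"id": 4, "action": "regulatory", "timing": "post-closing"},
]
print(to_checklist(findings))  # [(1, False), (2, True)]
```

The function lists what to exclude rather than what to include, so anything it doesn't recognize errs toward over-handoff.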


**Successor liability.** Flag:
- Pending or threatened tort/products-liability claims
- Environmental matters and cleanup obligations
- Bulk-sale/fraudulent-transfer exposure (is the seller retaining enough assets to pay its remaining creditors?)
- The seller's post-closing dissolution plan (if the seller dissolves, plaintiffs chase the buyer)
- Whether the purchase agreement has an assumed/excluded-liabilities schedule that actually covers the known exposures

Even in asset deals, the "de facto merger," "mere continuation," and "product line" doctrines can transfer liability where the governing jurisdiction recognizes them. This is the analysis that surprises buy-side clients who think they're buying assets clean.

## Batch processing

For large categories (e.g., 300 contracts), process in batches. After each batch, update the running issues list and flag anything 🔴 immediately. Don't hold a deal-affecting issue until the full category is done.
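
A minimal sketch of that loop, assuming a batch size of 25. `review_in_batches`, the `extract` and `alert` callbacks, and the stub data are hypothetical stand-ins for the actual document review and the message to the deal team.

```python
def review_in_batches(docs, extract, alert, size=25):
    """Review docs in batches, alerting on red findings after each batch."""
    running = []
    for start in range(0, len(docs), size):  # assumption: fixed batch size
        batch = docs[start:start + size]
        found = [f for doc in batch for f in extract(doc)]
        running.extend(found)  # update the running issues list
        reds = [f["doc"] for f in found if f["severity"] == "red"]
        if reds:
            # Fires now, before the next batch starts.
            alert(start + len(batch), reds)
    return running


def extract_stub(doc):
    """Hypothetical stand-in: canned severities for two documents."""
    canned = {"doc-007": "red", "doc-040": "yellow"}
    return [{"doc": doc, "severity": canned[doc]}] if doc in canned else []


docs = [f"doc-{i:03d}" for i in range(60)]
alerts = []
running = review_in_batches(
    docs, extract_stub, lambda reviewed, reds: alerts.append((reviewed, reds))
)
print(alerts)  # [(25, ['doc-007'])]
```

In this run the red finding surfaces after 25 of 60 documents. Smaller batches shorten that delay at the cost of more frequent updates.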

## Close with the next-steps decision tree

End with the next-steps decision tree per CLAUDE.md `## Outputs`. Customize the options to what this skill just produced — the five default branches (draft the X, escalate, get more facts, watch and wait, something else) are a starting point, not a lock-in. The tree is the output; the lawyer picks.

If the extraction surfaced more than ~10 issues, or any time the user asks, offer the dashboard (see CLAUDE.md `## Outputs → Dashboard offer for data-heavy outputs`). Shape the offer for this output: counts by severity (🔴 / 🟠 / 🟡 / 🟢), counts by house category, and a sortable grid of issues with materiality, category, and VDR source.
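
The trigger and the three pieces of the offer, as a minimal sketch that treats "~10" as a hard cutoff of 10 and materiality as a dollar figure. `dashboard_offer`, the dict keys, and the sample issues are hypothetical, and no rendering is shown.

```python
from collections import Counter


def dashboard_offer(issues, user_asked=False, cutoff=10):
    """Return the data behind the offer, or None when no offer is due."""
    # Assumption: "more than ~10" is read as strictly more than `cutoff`.
    if len(issues) <= cutoff and not user_asked:
        return None
    grid = [(i["materiality"], i["category"], i["source"]) for i in issues]
    return {
        "by_severity": Counter(i["severity"] for i in issues),
        "by_category": Counter(i["category"] for i in issues),
        # Assumption: numeric materiality, largest first as the default sort.
        "grid": sorted(grid, reverse=True),
    }


# Hypothetical sample issues.
issues = [
    {"severity": "yellow", "category": "IP",
     "materiality": 50_000, "source": "/03-IP/license.pdf"},
    {"severity": "red", "category": "Material Contracts",
     "materiality": 900_000, "source": "/02-Contracts/msa.pdf"},
]
print(dashboard_offer(issues))  # None
offer = dashboard_offer(issues, user_asked=True)
```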

## What this skill does not do

- It doesn't make the materiality call on close cases. It applies the threshold; a human decides the borderline.
- It doesn't negotiate reps and warranties. It produces the findings that inform them.
- It doesn't replace bulk AI review. For high-volume clause extraction, hand off to Luminance/Kira per `~/.claude/plugins/config/claude-for-legal/corporate-legal/CLAUDE.md`. This skill is for the judgment layer.
