---
name: entity-compliance
description: >
  Entity compliance tracker — initialize, report upcoming deadlines, update
  status, run health audit, export to CSV. Maintains a compliance-tracker.yaml
  built from the entity table, calculates filing deadlines by entity and
  jurisdiction, and surfaces what's due in the next 30/60/90 days. Use when
  user says "entity compliance", "filing deadlines", "annual reports due",
  "entity tracker", "what filings are due", "entity health", or "good standing".
argument-hint: "[--init | --rebuild | --report [--days N] | --update [--from-report] | --sweep | --audit | --export [--format csv|table]]"
---

# /entity-compliance

1. Load `~/.claude/plugins/config/claude-for-legal/corporate-legal/CLAUDE.md` → `## Entity Management` (entity table, jurisdictions, registered agent).
2. Route to the correct mode below based on flag:
   - No flag, `--init`, or `--rebuild`: Mode 1 (initialize tracker from entity table)
   - `--report`: Mode 2 (surface upcoming deadlines and overdue items)
   - `--update`: Mode 3a (manual status update); with `--from-report`, Mode 3b (update from an uploaded agent report)
   - `--sweep`: Mode 3c (walk through unknown/overdue items one by one)
   - `--audit`: Mode 4 (full health audit)
   - `--export`: Mode 5 (produce CSV or table export)
3. Read/write `~/.claude/plugins/config/claude-for-legal/corporate-legal/entities/compliance-tracker.yaml`.
4. After any update: show summary of changes and next action.
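
The flag-to-mode routing in step 2 can be sketched with `argparse`. This is only an illustration of the decision table: the `route` function is hypothetical, and treating the mode flags as mutually exclusive is an assumption. The defaults (90 days, CSV) come from Modes 2 and 5.

```python
import argparse


def route(argv):
    """Hypothetical helper: return (mode, parsed_args) for a list of flags."""
    parser = argparse.ArgumentParser(prog="entity-compliance")
    # Assumption: only one mode flag is allowed per invocation.
    modes = parser.add_mutually_exclusive_group()
    for flag in ("init", "report", "update", "sweep", "audit", "export"):
        modes.add_argument(f"--{flag}", action="store_true")
    parser.add_argument("--rebuild", action="store_true")
    parser.add_argument("--days", type=int, default=90)
    parser.add_argument("--from-report", action="store_true")
    parser.add_argument("--format", choices=["csv", "table"], default="csv")
    args = parser.parse_args(argv)

    if args.report:
        return "2", args
    if args.update:
        return ("3b" if args.from_report else "3a"), args
    if args.sweep:
        return "3c", args
    if args.audit:
        return "4", args
    if args.export:
        return "5", args
    # No flag, --init, and --rebuild all fall through to Mode 1.
    return "1", args
```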

---

## Purpose

Annual reports, franchise taxes, Statements of Information, biennial filings —
every entity in every state has its own schedule and its own consequences for
missing the deadline. This skill maintains a single YAML tracker that knows
what's due, when, and for which entity. It's lightweight by design: the tracker
is a file you own, Claude updates it on command, and you export it when you need
to share it.

## Important: deadline reference caveat

> The filing deadlines in this skill's reference table reflect publicly available
> requirements as of the skill's build date. State filing requirements and due
> dates can change. **Always confirm deadlines with your registered agent or
> directly with the relevant Secretary of State before relying on them for
> compliance purposes.** If you use CT Corp, National Registered Agents, or
> another registered agent service, their compliance calendar is authoritative
> for your specific entities — use this tracker to organize and surface their
> data, not to replace it.

## Jurisdiction assumption

> This tracker computes deadlines against the state or country of formation / qualification recorded per entity. Filing rules, due-date mechanics, and fee structures vary materially by jurisdiction. If an entity's actual footprint differs from what's in `~/.claude/plugins/config/claude-for-legal/corporate-legal/CLAUDE.md` (undisclosed foreign qualification, dissolved entities, jurisdictional re-domestication, international filings managed by a local agent), the output may not apply as written — confirm with the registered agent or local counsel for that jurisdiction.

## Entity-type disambiguation (especially Delaware)

> The filing calendar depends on **entity type**, not just jurisdiction. Treating a "Delaware entity" as a single bucket is a common and consequential error — DE corporations, DE LLCs, and DE LPs have different filings, different deadlines, and different consequences for a miss. Confirm the entity type from the entity table before computing or reporting a deadline, and never copy a deadline from one entity-type to another in the same state.
>
> **Delaware — the split that matters:**
>
> - **DE Corporation (Inc., Corp.):** Annual report AND franchise tax, both due **March 1**. Franchise tax is calculated by the authorized-shares method or the assumed-par-value capital method (whichever is lower); the annual report captures director / officer information. Statutory basis: 8 Del. C. §§ 501–502 [verify current].
> - **DE LLC:** No annual report required. Annual tax is a **flat $300**, due **June 1**. Statutory basis: 6 Del. C. § 18-1107(d) [verify current fee and date].
> - **DE LP:** No annual report required. Annual tax is a **flat $300**, due **June 1** (parallel to the LLC rule). Statutory basis: 6 Del. C. § 17-1109 [verify current].
>
> A DE LLC is NOT required to file a March 1 annual report. Recording that deadline for an LLC carries real risk: spurious "overdue" flags can mask the actual June 1 exposure, or, worse, a user who treats the March 1 corporation rule as universal misses the June 1 LLC deadline entirely. If the entity table records a Delaware entity without a type, flag it as `type_unknown` and ask the user to confirm before computing either deadline.
>
> The same entity-type discipline applies in every other jurisdiction with divergent filing regimes by entity type (e.g., CA corp Statement of Information vs. CA LLC SOI cadence; TX franchise tax applies to corporations, LLCs, and LPs but with different no-tax-due thresholds). When the reference table for a jurisdiction is populated, make sure it is indexed by entity type, not just by state.
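
A minimal sketch of indexing by jurisdiction and entity type together, so an LLC can never inherit a corporation's March 1 date. The `CALENDAR` table and `deadlines_for` helper are hypothetical; the Delaware dates are copied from the notes above and still need confirming with the registered agent.

```python
from datetime import date

# Hypothetical table keyed by (state, entity type); values are (filing, month, day).
# Dates copied from the Delaware notes above: verify current before relying on them.
CALENDAR = {
    ("DE", "Corporation"): [("Annual Report", 3, 1), ("Franchise Tax", 3, 1)],
    ("DE", "LLC"): [("Annual Tax", 6, 1)],
    ("DE", "LP"): [("Annual Tax", 6, 1)],
}


def deadlines_for(state, entity_type, year):
    """Hypothetical helper: return (flag, [(filing, due_date), ...])."""
    if not entity_type:
        # No type recorded: compute nothing and ask the user to confirm.
        return "type_unknown", []
    filings = CALENDAR.get((state, entity_type))
    if filings is None:
        # Never fall back to another entity type in the same state.
        return "unknown", []
    return "ok", [(name, date(year, month, day)) for name, month, day in filings]
```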

---

## Tracker file

Lives at `~/.claude/plugins/config/claude-for-legal/corporate-legal/entities/compliance-tracker.yaml`. Structure:

```yaml
# Entity Compliance Tracker
# Generated: [date]
# Last updated: [date]
# Disclaimer: deadlines are reference only — confirm with registered agent or Secretary of State

metadata:
  company: "[Company Name]"
  generated: "[date]"
  last_updated: "[date]"
  last_audit: "[date or null]"

custom_jurisdictions:   # manually added — US states or countries not in built-in reference table
  []                    # populated when a new jurisdiction is encountered

entities:
  - name: "[Entity Name]"
    type: "[Corporation / LLC / LP / other]"
    state_of_formation: "[state]"
    formation_date: "[date or null]"
    status: "[active / dormant / dissolving]"
    registered_agent: "[CT Corp / National / in-house / other]"
    notes: ""

    jurisdictions:
      - state: "[state]"
        qualification: "[domestic / foreign]"
        qualified_date: "[date or null]"
        agent_managed: false   # set true for international entities where a local agent handles compliance
        local_agent: "[name or null]"
        filings:
          - type: "[Annual Report / Franchise Tax / Statement of Information / Biennial Statement / other]"
            due_date: "[YYYY-MM-DD]"
            due_basis: "[fixed date / anniversary month / other]"
            last_filed: "[date or null]"
            last_fee: "[amount or null]"
            status: "[current / due_soon / overdue / unknown]"
            confirmed_good_standing: "[date or null]"
            notes: ""
```

Status values:
- `current` — filed for current period, nothing due within 90 days
- `due_soon` — due within 90 days
- `overdue` — past due date with no filed date recorded
- `unknown` — no information; needs manual confirmation
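
The tracker uses an entity → jurisdiction → filing nesting. A minimal sketch of walking it plus a sanity check, assuming the YAML has already been loaded into plain dicts and dates are kept as quoted strings. Both function names are hypothetical.

```python
from datetime import date

VALID_STATUSES = {"current", "due_soon", "overdue", "unknown"}


def iter_filings(tracker):
    """Hypothetical helper: yield (entity, jurisdiction, filing) for every filing."""
    for entity in tracker["entities"]:
        for jurisdiction in entity["jurisdictions"]:
            for filing in jurisdiction["filings"]:
                yield entity, jurisdiction, filing


def validate(tracker):
    """Hypothetical helper: list filings with a bad status or unparseable due date."""
    problems = []
    for entity, jurisdiction, filing in iter_filings(tracker):
        label = f"{entity['name']} / {jurisdiction['state']} / {filing['type']}"
        if filing["status"] not in VALID_STATUSES:
            problems.append(f"{label}: bad status")
        try:
            date.fromisoformat(filing["due_date"])
        except (TypeError, ValueError):
            problems.append(f"{label}: bad due_date")
    return problems
```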

---

## Mode 1: Initialize

Run when no tracker exists, or with `--rebuild` to regenerate from scratch.

### Step 1: Load entity table

Read `~/.claude/plugins/config/claude-for-legal/corporate-legal/CLAUDE.md` → `## Entity Management` → Entity table. If the entity table
is populated (from org chart upload at cold-start), use it directly. If not,
ask the user to either run the cold-start module or provide the entity list.

### Step 2: For each entity × jurisdiction, confirm the filing requirements

For each entity, confirm the current filing schedule with the registered agent or the relevant Secretary of State. State filing schedules change (some states move from fixed dates to anniversary-based schedules and back, fee structures are revised, filing categories are reclassified). Do not rely on a cached schedule. The tracker records the dates you confirm; update them when your registered agent sends reminders.

For each jurisdiction where the entity is registered (domestic or foreign):

1. Ask the user whether they have a current compliance report from the registered agent — that's the most authoritative source.
2. If not, ask the user what they know (filing type, due-date basis, last filed date, typical fee). Record what they provide.
3. For anything the user does not know, flag the entity × jurisdiction entry as `unknown` — do not populate dates from a cached reference. The user's next step is to confirm with the registered agent or Secretary of State.

**Capture details in the tracker rather than a reference table:**

> I don't have filing requirements for [Jurisdiction] in the reference table.
> Let me capture them so we can track this going forward.
>
> For [Entity] in [Jurisdiction]:
> 1. What type of filing is required? (Annual report, franchise tax, confirmation
>    statement, annual return, or something else?)
> 2. When is it due? (Fixed date like May 1, anniversary month, or other?)
> 3. What's the typical fee? (Approximate is fine — or "unknown".)
> 4. Who is your registered agent or local filing agent there?

Store the answers in the tracker's `custom_jurisdictions` block:

```yaml
custom_jurisdictions:
  - jurisdiction: "[State / Country]"
    jurisdiction_type: "[US state / Canada province / EU member state / other]"
    filings:
      - type: "[filing type]"
        due_basis: "[fixed: MM-DD / anniversary month / other description]"
        typical_fee: "[amount or unknown]"
        notes: "[any other relevant information — e.g., local agent required, filing in local language]"
    added_by: "manual"
    added_date: "[date]"
```

This custom definition is then applied to all entities in that jurisdiction.
Future `--init` runs and entity additions will use it automatically.

**International jurisdictions specifically:**

International filings vary enormously by jurisdiction. Always go through the
custom definition flow above — confirm the filing type, cadence, and fee with
the local filing agent or registered office agent before populating the tracker.

For international entities, also ask:
- Is there a local filing agent or registered office agent handling compliance?
  If yes, note the agent name — the tracker can flag when to follow up with them
  rather than calculating due dates independently.
- Is the entity required to file any group-level reports in this jurisdiction
  (e.g., country-by-country reporting, beneficial ownership registers,
  economic substance filings)?

Flag international entities with a local agent as `agent_managed: true` in the
tracker. The report mode will list them separately with a note to confirm status
with the local agent rather than showing a calculated due date.

For anniversary-based filings, calculate the due date from the `formation_date` in the tracker.
If `formation_date` is null, set status to `unknown` and flag for confirmation.

### Step 3: Write the tracker

Generate `~/.claude/plugins/config/claude-for-legal/corporate-legal/entities/compliance-tracker.yaml` with all entities and their
calculated filing requirements. Set initial status:
- `current` if last_filed is within the current filing period
- `due_soon` if due within 90 days and no last_filed for current period
- `overdue` if due date has passed and no last_filed for current period
- `unknown` if formation_date is missing or state is not in reference table
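
The four rules can be sketched as an ordered check. The `initial_status` helper and its `period_start` parameter (first day of the current filing period) are hypothetical. The rules do not cover an unfiled item due more than 90 days out, so the helper returns `None` for that case.

```python
from datetime import date, timedelta


def initial_status(due_date, last_filed, period_start, today, window_days=90):
    """Hypothetical helper: dates are `date` objects; due_date and last_filed may be None."""
    if due_date is None:
        # No confirmed requirement or no formation date to calculate from.
        return "unknown"
    if last_filed is not None and last_filed >= period_start:
        # Checked before the date tests so a filed item is never marked overdue.
        return "current"
    if due_date < today:
        return "overdue"
    if due_date <= today + timedelta(days=window_days):
        return "due_soon"
    # Unfiled and more than 90 days out: not covered by the four rules.
    return None
```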

Show a summary after generating:

```
Entity compliance tracker initialized.

Entities: [N]
Total jurisdictions: [N]
Filings tracked: [N]

Status summary:
  ✅ Current:   [N]
  ⏰ Due soon:  [N] (next 90 days)
  🔴 Overdue:   [N]
  ❓ Unknown:   [N] (confirm with registered agent)

Run /corporate-legal:entity-compliance --report to see what's due.
```

---

## Mode 2: Report

Surfaces upcoming deadlines and flags overdue items. Default: next 90 days.

```
/corporate-legal:entity-compliance --report [--days 30|60|90|180]
```

Output format:

```
ENTITY COMPLIANCE REPORT — [date]
[Company Name]

🔴 OVERDUE ([N]):
  [Entity] / [State] / [Filing type] — was due [date]

⏰ DUE WITHIN [N] DAYS ([N]):
  [Entity] / [State] / [Filing type] — due [date]  [registered agent]
  [Entity] / [State] / [Filing type] — due [date]

✅ RECENTLY FILED ([N] in last 90 days):
  [Entity] / [State] / [Filing type] — filed [date]

❓ UNKNOWN STATUS ([N]):
  [Entity] / [State] / [Filing type] — no information; confirm with registered agent

🌐 AGENT-MANAGED ([N]):
  [Entity] / [Country] / [Filing type] — managed by [local agent]; confirm status directly
  [Entity] / [Country] — no local agent recorded; add one with --update

GOOD STANDING:
  Last confirmed: [date]
  Entities with confirmed good standing: [N] of [total]
  Entities not confirmed in last 12 months: [list]
```

If the tracker covers more than ~10 entities, or any time the user asks: offer the dashboard (see CLAUDE.md `## Outputs → Dashboard offer for data-heavy outputs`). Shape the offer for this output — counts by filing status (overdue / due soon / filed / unknown), counts by good-standing state, and a sortable entity table with jurisdiction, filing type, and next due date.
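
A minimal sketch of sorting one filing into the report's sections. It leaves filings marked `current` out of the overdue and due-within sections, since those are filed for the current period. The `report_sections` helper and the section keys are hypothetical.

```python
from datetime import date, timedelta


def report_sections(filing, agent_managed, today, days=90):
    """Hypothetical helper: list the report sections a filing belongs in."""
    if agent_managed:
        # Listed separately, with no calculated due date.
        return ["agent_managed"]
    if filing["status"] == "unknown" or filing["due_date"] is None:
        return ["unknown"]

    sections = []
    # `current` means filed for the current period.
    if filing["status"] != "current":
        due = date.fromisoformat(filing["due_date"])
        if due < today:
            sections.append("overdue")
        elif due <= today + timedelta(days=days):
            sections.append("due_within")

    # The recently-filed window stays at 90 days regardless of --days.
    if filing["last_filed"] is not None:
        filed = date.fromisoformat(filing["last_filed"])
        if today - timedelta(days=90) <= filed <= today:
            sections.append("recently_filed")
    return sections
```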

---

## Mode 3: Update

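Updates one or more entities in the tracker. There are three sub-modes (3a, 3b, 3c); the consequential-action gate applies whenever any of them records a filing.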

### Consequential-action gate (file SOI / annual report)

**Before directing or confirming a filing:** Read `## Who's using this` in `~/.claude/plugins/config/claude-for-legal/corporate-legal/CLAUDE.md`. If the Role is **Non-lawyer**:

> Filing a Statement of Information, annual report, or franchise tax return with a Secretary of State has legal consequences — it's a formal representation from the entity, it carries fees, and missed or incorrect filings can cause loss of good standing or franchise-tax defaults. Have you reviewed this with an attorney (or a qualified registered agent) before filing? If yes, proceed to record the filing. If no, here's a brief to bring to them:
>
> - Entity, jurisdiction, filing type, and due date
> - What the tracker says about the last filing (date, fee, officer/director information last reported)
> - Open questions (is the officer/director information still accurate; has the registered agent changed; has the principal office changed)
> - What could go wrong (out-of-date officer information, missed deadline triggering franchise tax or dissolution, fee calculation error)
> - What to ask the attorney (is a filing actually needed this year; are there any charter amendments or officer changes that need to be reflected; who should sign)
>
> If you need to find an attorney, solicitor, barrister, or other authorised legal professional: contact your professional regulator (state bar in the US, SRA/Bar Standards Board in England & Wales, Law Society in Scotland/NI/Ireland/Canada/Australia, or your jurisdiction's equivalent) for a referral service.

Do not record a new `last_filed` date past this gate without an explicit yes. Tracker reads, deadline reports, and "what's due soon" output do not require the gate.

### 3a: Manual update

```
/corporate-legal:entity-compliance --update
```

Attorney tells Claude what was filed:
> "We filed the Delaware annual report for [Entity] on March 1. Fee was $450."

Claude updates:
- `last_filed` → March 1 of the filing year
- `last_fee` → $450
- `status` → `current`
- `last_updated` in metadata
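
The update and the gate together can be sketched as one function, so nothing is written for a non-lawyer without an explicit yes. The `record_filing` helper and its parameters are hypothetical.

```python
def record_filing(tracker, filing, filed_on, fee, today, role,
                  reviewed=False):
    """Hypothetical helper: return True if the filing was recorded."""
    # Gate: a non-lawyer needs an explicit yes before last_filed changes.
    if role.startswith("Non-lawyer") and reviewed is not True:
        return False
    filing["last_filed"] = filed_on
    filing["last_fee"] = fee
    filing["status"] = "current"
    tracker["metadata"]["last_updated"] = today
    return True
```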

### 3b: Registered agent report upload

```
/corporate-legal:entity-compliance --update --from-report
```

The user uploads a CT Corp, National Registered Agents, or similar compliance
report (PDF, CSV, or Excel). Claude reads it and updates the matching entities.

From the report, extract for each entity:
- Filing type and due date
- Last filed date (if present)
- Good standing status and date confirmed
- Any flags or warnings from the agent

Match report entities to tracker entities by name (flag near-matches for
confirmation — "Acme Holdings LLC" vs. "Acme Holdings, LLC" are probably
the same entity).

After processing:
```
Updated [N] entities from report.

Matched: [N]
Unmatched (in report, not in tracker): [list — may need to add to entity table]
Not in report (in tracker, no update): [list — status unchanged]
```
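
A minimal sketch of the name matching behind that summary, assuming a near-match means "identical after ignoring case, punctuation, and spacing". Both function names are hypothetical, and punctuation-insensitive comparison is only one possible technique.

```python
import re


def normalize(name):
    """Hypothetical helper: drop case, punctuation, and extra whitespace."""
    # Suffixes such as LLC or Inc are kept, so different entity types stay distinct.
    return " ".join(re.sub(r"[^\w\s]", "", name.casefold()).split())


def match_entities(report_names, tracker_names):
    """Hypothetical helper: group names into the summary's categories."""
    by_key = {normalize(name): name for name in tracker_names}
    matched, near, unmatched = [], [], []
    for name in report_names:
        if name in tracker_names:
            matched.append(name)
        elif normalize(name) in by_key:
            # Near-match: hold for user confirmation, do not update yet.
            near.append((name, by_key[normalize(name)]))
        else:
            unmatched.append(name)
    seen = set(matched) | {tracker_name for _, tracker_name in near}
    not_in_report = [name for name in tracker_names if name not in seen]
    return {"matched": matched, "near": near,
            "unmatched": unmatched, "not_in_report": not_in_report}
```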

### 3c: Bulk status sweep

```
/corporate-legal:entity-compliance --sweep
```

Walks through each entity with `unknown` or `overdue` status and asks for
current information one at a time:

> [Entity] / [State] / [Filing type] — currently showing as [status].
> Has this been filed? If yes, when and what was the fee?

Updates tracker after each confirmation. Produces a completion summary.

---

## Mode 4: Health audit

```
/corporate-legal:entity-compliance --audit
```

A broader review than filing status alone. Surfaces:

**Filing compliance:**
- Overdue items (from report mode)
- Unknown status items

**Entity health:**
- Entities marked as `dormant` — flag for review: should these be dissolved?
  Carrying dormant entities costs money (annual fees, registered agent fees)
  and creates ongoing compliance obligations.
- Entities with formation_date older than 5 years and status `dormant` — flag
  as dissolution candidates.
- Entities missing formation_date — flag as data gap.

**Good standing gaps:**
- Entities with no `confirmed_good_standing` date — unknown whether in good
  standing; risk if a transaction requires a certificate on short notice.
- Entities with `confirmed_good_standing` older than 12 months — stale; worth
  refreshing, especially if M&A or financing is anticipated.

**Foreign qualification gaps:**
- Based on `~/.claude/plugins/config/claude-for-legal/corporate-legal/CLAUDE.md` entity table: are there states in the company's
  operational footprint (offices, employees) where entities are not foreign
  qualified? This requires the attorney to confirm operational presence —
  Claude can flag the question but cannot determine presence independently.

**Intercompany agreement gaps:**
- From `~/.claude/plugins/config/claude-for-legal/corporate-legal/CLAUDE.md`: if intercompany agreements are marked as partial or no,
  flag which entity relationships likely need agreements (parent-subsidiary
  services, IP licenses, loans).
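
The date-driven checks (entity health and good standing) can be sketched as follows; the foreign qualification and intercompany questions are left out. The helper names and flag strings are hypothetical.

```python
from datetime import date


def years_before(day, years):
    """Hypothetical helper: same calendar day N years earlier (Feb 29 becomes Feb 28)."""
    try:
        return day.replace(year=day.year - years)
    except ValueError:
        return day.replace(year=day.year - years, day=28)


def audit_entity(entity, today):
    """Hypothetical helper: return audit flags for one tracker entity."""
    flags = []
    formed = entity["formation_date"]
    if formed is None:
        flags.append("missing_formation_date")
    if entity["status"] == "dormant":
        flags.append("dormant_review")
        if formed and date.fromisoformat(formed) < years_before(today, 5):
            flags.append("dissolution_candidate")

    confirmed = [f["confirmed_good_standing"]
                 for jurisdiction in entity["jurisdictions"]
                 for f in jurisdiction["filings"]
                 if f["confirmed_good_standing"]]
    if not confirmed:
        flags.append("good_standing_no_record")
    # YYYY-MM-DD strings sort chronologically, so max() is the latest date.
    elif date.fromisoformat(max(confirmed)) < years_before(today, 1):
        flags.append("good_standing_stale")
    return flags
```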

Output format:

```
ENTITY HEALTH AUDIT — [date]

FILING COMPLIANCE
  Overdue: [N]
  Unknown status: [N]
  Action: run --sweep to confirm unknown items

DORMANT ENTITIES ([N])
  [List of dormant entities with age and annual carrying cost if known]
  Dissolution candidates (>5 years dormant): [list]

GOOD STANDING
  No record: [N] entities
  Stale (>12 months): [N] entities
  Consider refreshing before: [any upcoming transactions or contract renewals if known]

POTENTIAL GAPS
  Foreign qualification: [flag question — confirm operational presence in:]
    [list of states from `~/.claude/plugins/config/claude-for-legal/corporate-legal/CLAUDE.md` footprint not in tracker as qualified]
  Intercompany agreements: [status from `~/.claude/plugins/config/claude-for-legal/corporate-legal/CLAUDE.md`]

RECOMMENDED ACTIONS
  1. [Highest priority action]
  2. [etc.]
```

---

## Mode 5: Export

```
/corporate-legal:entity-compliance --export [--format csv|table]
```

Produces a flat export suitable for sharing with finance, legal ops, or
an outside registered agent. Default: CSV.

CSV columns:
`Entity Name, Entity Type, State of Formation, Formation Date, Status,
Registered Agent, Jurisdiction, Qualification Type, Filing Type, Due Date,
Last Filed, Last Fee, Good Standing Confirmed, Notes`

One row per filing per jurisdiction. Multiple rows per entity (one per
jurisdiction × filing type combination).
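
A minimal sketch of flattening the tracker into those columns. The `export_rows` helper is hypothetical, and two mappings are assumptions: `Status` is read as the entity's status (it sits among the entity-level columns) and `Notes` as the filing's notes.

```python
COLUMNS = [
    "Entity Name", "Entity Type", "State of Formation", "Formation Date", "Status",
    "Registered Agent", "Jurisdiction", "Qualification Type", "Filing Type",
    "Due Date", "Last Filed", "Last Fee", "Good Standing Confirmed", "Notes",
]


def export_rows(tracker):
    """Hypothetical helper: yield one dict per jurisdiction x filing type."""
    for entity in tracker["entities"]:
        for jurisdiction in entity["jurisdictions"]:
            for filing in jurisdiction["filings"]:
                values = [
                    entity["name"], entity["type"], entity["state_of_formation"],
                    entity["formation_date"],
                    entity["status"],  # assumption: entity status, not filing status
                    entity["registered_agent"],
                    jurisdiction["state"], jurisdiction["qualification"],
                    filing["type"], filing["due_date"], filing["last_filed"],
                    filing["last_fee"], filing["confirmed_good_standing"],
                    filing["notes"],  # assumption: filing-level notes
                ]
                # Null values become empty cells.
                yield dict(zip(COLUMNS, ("" if v is None else v for v in values)))
```

These rows are not yet safe to write: every sourced cell still has to go through the formula injection defense at the end of this skill.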

If `--format table`: produce a markdown table suitable for pasting into
a report or Slack message, showing only the next 90 days of filings.

---

## What this skill does not do

- It does not file anything. Output is a tracker and a to-do list; filing
  is done by the attorney, outside counsel, or registered agent.
- It does not pull good standing certificates. It tracks when certificates
  were last confirmed; obtaining them is manual or via registered agent.
- It does not determine whether foreign qualification is required in a given
  state. That analysis depends on facts about business activity that the
  attorney must confirm.
- It does not replace a registered agent service for companies with complex
  multi-entity structures. CT Corp, National Registered Agents, and similar
  services have dedicated compliance teams and direct state relationships.
  This skill is best suited for smaller organizations without agent support,
  or as a lightweight layer on top of agent data for organizations that do
  have support.
- The filing deadline reference table is not legal advice and may not reflect
  current requirements. Confirm all deadlines before relying on them.


## Formula injection defense

Before writing any cell in Excel, Sheets, or CSV output, neutralize formula injection. Counterparty-sourced text (contract quotes, party names, registered agent data, CLM exports) is attacker-controlled. A cell starting with `=`, `+`, `-`, `@`, `\t` (tab), `\r` (carriage return), or `\n` (newline) will be interpreted as a formula or break the row structure.

- **Prefix with a single quote:** write `=SUM(A1:A10)` as `'=SUM(A1:A10)` (displayed as text, not executed)
- **Applies to every cell that contains text sourced from a document, a tool result, or a user paste.** Column headers you control and computed values you produce are safe.
- **CSV: also escape embedded commas, double quotes, newlines** (RFC 4180 quoting).
- This is not optional. A spreadsheet that triggers a macro or exfiltrates data via DDE when your user opens it in Excel is a supply-chain attack on your user.
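
A minimal sketch of both defenses for CSV output, assuming every data cell is treated as sourced text. The `neutralize` and `to_csv` helpers are hypothetical; the quoting itself is left to the standard `csv` module.

```python
import csv
import io

# Leading characters that can start a formula or break the row structure.
TRIGGERS = ("=", "+", "-", "@", "\t", "\r", "\n")


def neutralize(value):
    """Hypothetical helper: prefix risky text with a single quote."""
    text = "" if value is None else str(value)
    return "'" + text if text.startswith(TRIGGERS) else text


def to_csv(header, rows):
    """Hypothetical helper: build CSV text with neutralized, fully quoted cells."""
    buffer = io.StringIO()
    # QUOTE_ALL wraps every cell in quotes; embedded quotes are doubled by default.
    writer = csv.writer(buffer, quoting=csv.QUOTE_ALL, lineterminator="\r\n")
    writer.writerow(header)  # headers you control need no prefix
    for row in rows:
        # Assumption: all data cells are treated as sourced text.
        writer.writerow([neutralize(cell) for cell in row])
    return buffer.getvalue()
```

Quoting alone does not stop a formula from running, which is why the prefix is applied before the writer sees the cell.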
