---
name: integration-management
description: >
  Post-closing M&A integration tracker — phased workplan, consent tracking,
  contract assignment at scale, weekly status reports. Initializes from whatever
  deal artifacts are available (purchase agreement, deal summary, closing
  checklist) and connects to deal-context.md and closing-checklist.yaml from the
  M&A cold-start. Use when user says "integration", "post-close", "post-closing",
  "consents outstanding", "contract assignment", "integration status", or
  "what's left on the deal".
argument-hint: "[--init | --contracts | --report | --update | --export [--format csv|table] [--section all|consents|contracts|workplan]] [--deal [code]]"
---

# /integration-management

1. Load `deal-context.md` for deal code, target, close date, deal lead.
2. Load `integration-tracker.yaml` if it exists (or create on --init).
3. Use the workflow below.
4. Route by flag:
   - `--init`: Mode 1 — read PA, build phased workplan, consent tracker
   - `--contracts`: Mode 2 — import contract list (repository or upload), tier and classify
   - `--report`: Mode 3 — generate status report
   - `--update`: Mode 4 — manual update or parse uploaded status document
   - `--export`: Mode 5 — CSV or table export
5. Read/write `~/.claude/plugins/config/claude-for-legal/corporate-legal/deals/[code]/integration-tracker.yaml`.
6. After any write: show summary of changes and surface any new flags.

---

## Matter context

**Matter context.** Check `## Matter workspaces` in the practice-level CLAUDE.md. If `Enabled` is `✗` (the default for in-house users), skip the rest of this paragraph — skills use practice-level context and the matter machinery is invisible. If enabled and there is no active matter, ask: "Which matter is this for? Run `/corporate-legal:matter-workspace switch <slug>` or say `practice-level`." Load the active matter's `matter.md` for matter-specific context and overrides. Write outputs to the matter folder at `~/.claude/plugins/config/claude-for-legal/corporate-legal/matters/<matter-slug>/`. Never read another matter's files unless `Cross-matter context` is `on`.

---

## Purpose

Outside counsel closes the deal. Legal inherits the mess. This skill is the
program management layer for the legal workstream of post-closing integration:
consents, contract assignments, entity rationalization, IP recordals, and
purchase agreement (PA) obligations. It does not cover business integration, IT
systems, or HR org design. It tracks what's done, what's due, what's blocked,
and what needs a decision.

---

## Tracker file

Lives at `~/.claude/plugins/config/claude-for-legal/corporate-legal/deals/[code]/integration-tracker.yaml`. Read `deal-context.md` for
the deal code, target name, close date, and deal lead. Inherit any post-close
items from `closing-checklist.yaml` if it exists.

```yaml
# integration-tracker.yaml

metadata:
  deal_code: "[code]"
  target: "[company name]"
  close_date: "[YYYY-MM-DD]"
  deal_lead: "[name]"
  outside_counsel: "[firm and lead attorney]"
  last_updated: "[date]"
  last_status_report: "[date or null]"

pa_dates:
  required_consents_deadline: "[YYYY-MM-DD — extract from PA]"
  rep_survival_expires: "[YYYY-MM-DD]"
  escrow_release: "[YYYY-MM-DD or null]"
  earnout_milestones:
    - description: "[milestone]"
      measurement_date: "[YYYY-MM-DD]"
      payment_date: "[YYYY-MM-DD]"
      owner: "finance"   # always finance — legal tracks date only

workplan:
  day_1:
    target_date: "[close_date + 7 days]"
    items: []
  day_30:
    target_date: "[close_date + 30 days]"
    items: []
  day_90:
    target_date: "[close_date + 90 days]"
    items: []
  day_180:
    target_date: "[close_date + 180 days]"
    items: []

required_consents: []
desired_consents: []

contracts:
  source: "[repository / manual-upload / disclosure-schedule]"
  repository_path: "[path or null]"
  last_imported: "[date]"
  total: 0
  tier_1: []
  tier_2: []
  tier_3: []
  tier_4: []
```
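
The four `target_date` fields are offsets from `close_date`, and `day_1` is 7 days
out rather than 1. A minimal sketch of that arithmetic, assuming calendar days with
no adjustment for weekends or holidays; `phase_targets` and the sample date are
hypothetical.

```python
from datetime import date, timedelta

# Offsets copied from the workplan block of the tracker template.
PHASE_OFFSETS = {"day_1": 7, "day_30": 30, "day_90": 90, "day_180": 180}


def phase_targets(close_date: str) -> dict:
    """Hypothetical helper: map each phase to its YYYY-MM-DD target date."""
    close = date.fromisoformat(close_date)
    # Assumption: calendar days, no roll-forward for weekends or holidays.
    return {
        phase: (close + timedelta(days=offset)).isoformat()
        for phase, offset in PHASE_OFFSETS.items()
    }


targets = phase_targets("2025-01-15")  # hypothetical close date
print(targets["day_1"])   # 2025-01-22
print(targets["day_90"])  # 2025-04-15
```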

**Workplan item structure:**
```yaml
- id: "W-001"
  description: "[action item]"
  phase: "[day_1 / day_30 / day_90 / day_180]"
  owner: "[legal-owns / legal-supports]"
  workstream: "[legal / hr / it / finance / real-estate / other]"
  priority: "[critical / high / medium / low]"
  deadline: "[YYYY-MM-DD or null]"
  deadline_basis: "[pa-obligation / regulatory / best-practice]"
  status: "[not_started / in_progress / complete / blocked / deferred]"
  blocker: "[description or null]"
  depends_on: "[item id or null]"
  notes: ""
```

**Consent entry structure:**
```yaml
- id: "CON-001"
  counterparty: "[name]"
  contract_type: "[customer / vendor / lease / IP-license / financial / other]"
  required_consent: true        # true = named in PA Required Consents schedule
  pa_deadline: "[YYYY-MM-DD]"   # only for required_consent: true
  status: "[not_started / outreach_sent / in_negotiation / obtained / waived / refused]"
  assigned_to: "[name or null]"
  outreach_date: "[date or null]"
  obtained_date: "[date or null]"
  notes: ""
```

**Contract entry structure:**
```yaml
- id: "C-001"
  name: "[contract name or filename]"
  counterparty: "[party name]"
  contract_type: "[MSA / SaaS / lease / IP-license / employment / NDA / other]"
  annual_value: "[amount or unknown]"
  assignment_mechanism: "[auto-assign / consent-required / coc-provision / silent]"
  tier: 1   # 1=Required Consent, 2=material+consent-required, 3=CoC, 4=auto-assign
  required_consent: false
  pa_deadline: "[YYYY-MM-DD or null]"
  status: "[not_reviewed / no_action / consent_pending / outreach_sent / in_negotiation / consent_obtained / assignment_complete / waived / refused / coc_triggered]"
  assigned_to: "[name or null]"
  notes: ""
  last_updated: "[date]"
```
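
Because the tracker is updated repeatedly, it can help to check entries against
these allowed values before a write. A minimal sketch for contract entries, assuming
the YAML has already been parsed into a dict; `validate_contract` is a hypothetical
helper, and the Required Consent checks come from the Mode 2 rules.

```python
# Allowed values from the contract entry structure and the Mode 2 mechanism table.
ALLOWED = {
    "assignment_mechanism": {
        "auto-assign", "consent-required", "coc-provision", "silent", "not_reviewed",
    },
    "status": {
        "not_reviewed", "no_action", "consent_pending", "outreach_sent",
        "in_negotiation", "consent_obtained", "assignment_complete",
        "waived", "refused", "coc_triggered",
    },
}


def validate_contract(entry: dict) -> list:
    """Hypothetical helper: return a list of problems (empty means valid)."""
    problems = []
    for field, allowed in ALLOWED.items():
        if entry.get(field) not in allowed:
            problems.append(f"{field}: unexpected value {entry.get(field)!r}")
    # A Required Consent is always tier 1 and carries a PA deadline.
    if entry.get("required_consent"):
        if entry.get("tier") != 1:
            problems.append("tier: Required Consent must be tier 1")
        if not entry.get("pa_deadline"):
            problems.append("pa_deadline: missing for Required Consent")
    return problems


sample = {  # hypothetical entry with a missing deadline
    "id": "C-001", "assignment_mechanism": "consent-required", "tier": 1,
    "required_consent": True, "pa_deadline": None, "status": "consent_pending",
}
print(validate_contract(sample))  # ['pa_deadline: missing for Required Consent']
```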

---

## Mode 1: Initialize

```
/corporate-legal:integration-management --init [--deal [code]]
```

### Step 1: Load deal context

Read `~/.claude/plugins/config/claude-for-legal/corporate-legal/deals/[code]/deal-context.md`. If it is not found, ask for the deal code
name, target company, close date, deal lead, and outside counsel, then create
deal-context.md with those answers.

Read `~/.claude/plugins/config/claude-for-legal/corporate-legal/deals/[code]/closing-checklist.yaml` if it exists. Any items marked as
post-closing become Day 1 or Day 30 workplan items (inherit status from
closing-checklist).

### Step 2: Read deal inputs

**A full purchase agreement produces the most complete tracker.** The PA's Required
Consents schedule and post-closing covenants section are the authoritative sources
for hard deadlines and legal obligations. But the skill can initialize usefully
from whatever is available: partial inputs produce a starter tracker for the
attorney to fill in rather than an empty page.

> What deal artifacts do you have available? Share whatever exists:
>
> **Ideal:** The purchase agreement (upload or connected document path). I'll read
> the post-closing covenants, Required Consents schedule, survival periods, escrow
> terms, and earn-out provisions.
>
> **Also useful — share any combination of:**
> - Deal summary or term sheet (gives me the key economics and timeline)
> - Integration to-do list or post-close checklist from outside counsel
> - Existing workplan or integration tracker (I'll import and continue from it)
> - Closing checklist — if generated by the M&A cold-start skill, I'll inherit it
>   automatically from `~/.claude/plugins/config/claude-for-legal/corporate-legal/deals/[code]/closing-checklist.yaml`
> - Required Consents list alone (if the PA is held by outside counsel)
>
> **If you have nothing written down:** Tell me the deal in plain terms — who was
> acquired, when it closed, what the main open items are — and I'll build a
> starter tracker from the standard Day 1/30/90/180 workplan that you edit.

**What changes based on what's provided:**

| Input | What you get |
|---|---|
| Full PA | Complete workplan + Required Consents with deadlines + PA dates |
| PA + contract list | Full tracker + contract assignment tier list |
| Deal summary / to-do list | Standard workplan skeleton, Required Consents as placeholders |
| Nothing | Standard workplan scaffold; attorney fills in consents and contract lists |

The tracker is designed to be built out progressively — a skeleton today, filled
in as more information becomes available.

**From the PA, extract:**

*Required Consents schedule:*
- For each consent: counterparty name, contract type, and the contractual
  deadline. Set `required_consent: true` and populate `pa_deadline`.

*Post-closing obligations:*
- Map each obligation to a workplan item. Assign it to a phase based on its
  deadline. Set `deadline_basis` to `pa-obligation`.

*Key dates:*
- Required Consents deadline — extract from the PA
- Rep and warranty survival expiry — pull the specific survival periods from the PA.
  General, fundamental, and tax reps typically have different survival periods; pull
  each one the PA defines and record them separately. Do not assume a default.
- Escrow release date(s) — extract from the PA
- Any earn-out measurement and payment dates — add to pa_dates.earnout_milestones,
  owner always set to "finance"

### Step 3: Build the phased workplan

Generate standard workplan items for each phase. Add PA obligations extracted
in Step 2. Items inherited from the closing checklist are pre-populated.

**Day 1 — legal-owns:**
- Entity name change filing (if acquired entity is being renamed) [priority: critical]
- Bank account signatory updates — notify bank with closing documentation [priority: critical]
- Registered agent notification of ownership change [priority: high]
- Key IP assignment execution — if any IP assignments were deferred from closing [priority: critical]
- Domain name and social media account transfer [priority: high]
- D&O insurance — confirm tail policy is bound for acquired entity directors [priority: critical]
- Secretary of State ownership notifications where required by state law [priority: high]

**Day 1 — legal-supports:**
- Employee announcement and communications (HR owns, legal reviews) [priority: critical]
- Benefits day-1 coverage confirmation (HR owns, legal advises on COBRA and plan terms)
- Customer communication letters (business owns, legal reviews for accuracy)

**Day 30 — legal-owns:**
- Required Consents initial push — contact all counterparties, document outreach [priority: critical]
- IP assignment recordal at USPTO (patents, trademarks) [priority: high]
- Copyright assignment filing [priority: medium]
- Trademark assignment recording [priority: high]
- Material contract review — complete tier 1 and tier 2 contract assignment analysis [priority: high]
- Insurance tail policy final confirmation [priority: high]

**Day 30 — legal-supports:**
- Data migration privacy review (IT owns, legal advises on data transfer mechanisms)
- Real estate lease review for assignment provisions (facilities owns, legal advises)

**Day 90 — legal-owns:**
- Required Consents deadline — all Required Consents must be obtained or escalated [priority: critical, deadline: pa_dates.required_consents_deadline]
- Entity rationalization decision — recommend keep separate / merge / dissolve [priority: high]
- Benefits plan assumption or termination documentation [priority: high]
- Secondary consent push — remaining outstanding consents [priority: high]
- Tier 3 change of control contract resolution [priority: critical]

**Day 90 — legal-supports:**
- Full HR harmonization documentation (HR owns, legal advises on employment law)

**Day 180 — legal-owns:**
- Entity merger filing — if rationalization decision is to merge [priority: high]
- Entity dissolution filing — if rationalization decision is to wind down [priority: high]
- Full contract novation — contracts requiring acquiror's name [priority: high]
- Rep survival tracking — note upcoming expiry date [priority: medium]

Show summary after generating:

```
Integration tracker initialized — [Deal code] / [Target]

Close date: [date]
Required Consents deadline: [date] ([N] days from today)
Rep survival expires: [date]

Workplan items: [N] ([N] legal-owns, [N] legal-supports)
Required Consents: [N] (from PA schedule)
Desired Consents: [N] (from diligence — no PA deadline)

Contract assignment: not yet imported — run --contracts to populate

Next step: run /corporate-legal:integration-management --contracts to import the
contract list, then --report to see your first status summary.
```

---

## Mode 2: Contract Assignment

```
/corporate-legal:integration-management --contracts [--deal [code]]
```

This mode initializes contract assignment tracking. It is separate from `--init`
so it can be run independently and re-run when the contract list changes.

### Step 1: Get the contract list

Two paths — use whichever applies:

**Path A: Connected repository**

> Is your contract repository connected? (Google Drive, Box, SharePoint,
> or a VDR that's still accessible post-close?)
>
> If yes: give me the folder path or folder name for the acquired company's
> contracts. I'll pull a list of what's there and read each contract for the
> assignment clause and counterparty.

Search the connected repository. For each document found:
- Extract filename and file path
- Read the document and identify the counterparty name, contract type (from
  header or subject matter), assignment clause text, change of control clause
  text if present, and annual value if stated

**Path B: Manual list upload**

> Upload a contract list. This can be:
> - The Material Contracts schedule from the PA disclosure schedules
> - A CSV or Excel export from their contract management system
> - A manually prepared list
>
> Minimum required columns: Contract Name, Counterparty. Helpful but optional:
> Contract Type, Annual Value, Assignment Clause text.

Read the uploaded list. For contracts where no assignment clause text is
provided, set assignment_mechanism to "not_reviewed" and flag for follow-up.

**Path C: Disclosure schedule**

If neither repository nor list is available, read the Material Contracts
schedule from the PA disclosure schedules (from the PA uploaded in --init).
This gives the minimum required list — parties and contract types. Assignment
clauses will need manual review.

### Step 2: Determine assignment mechanism

For each contract, classify the assignment mechanism:

| Mechanism | Definition | Tier |
|---|---|---|
| `consent-required` | Explicit clause prohibiting assignment without counterparty consent | 1 or 2 |
| `coc-provision` | Change of control clause giving counterparty termination or consent right triggered by the deal | 3 |
| `auto-assign` | No restriction, or explicit permission to assign to affiliates or successors | 4 |
| `silent` | No assignment clause — default to governing law. Research the governing-law default for contract assignment when the contract is silent and cite the controlling rule. Flag for attorney review. | 2 |
| `not_reviewed` | Could not read or locate assignment clause | Flag for manual review |

For contracts flagged in the Required Consents PA schedule: override tier to 1
regardless of assignment mechanism classification.
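
The table and the override reduce to a small lookup. A minimal sketch, assuming
`None` stands for "no tier yet, flag for manual review"; `assign_tier` and its
parameters are hypothetical names.

```python
from typing import Optional

# Tier when the contract is NOT named in the Required Consents schedule.
MECHANISM_TIER = {
    "consent-required": 2,
    "coc-provision": 3,
    "auto-assign": 4,
    "silent": 2,           # also flagged for attorney review
    "not_reviewed": None,  # assumption: None means no tier until reviewed
}


def assign_tier(mechanism: str, in_required_schedule: bool) -> Optional[int]:
    """Hypothetical helper: apply the mechanism table, then the schedule override."""
    if mechanism not in MECHANISM_TIER:
        raise ValueError(f"unknown mechanism: {mechanism}")
    # The PA schedule wins regardless of mechanism.
    if in_required_schedule:
        return 1
    return MECHANISM_TIER[mechanism]


print(assign_tier("consent-required", False))  # 2
print(assign_tier("coc-provision", True))      # 1
```

A `coc-provision` contract named in the schedule moves to tier 1, so its
`assignment_mechanism` field is what preserves the change of control signal.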

### Step 3: Tier assignment

```
Tier 1 — Required Consents: [N] contracts
  Named in PA schedule, hard deadline [date], must obtain consent

Tier 2 — Material, consent required: [N] contracts
  Assignment restriction present or contract silent, not in PA schedule
  Recommended timeline: obtain by Day 90

Tier 3 — Change of control provisions: [N] contracts ⚠️
  Counterparty has termination or consent right triggered by close
  ACTION REQUIRED: contact counterparty immediately — CoC may already be triggered

Tier 4 — Auto-assign / no action: [N] contracts
  Assigns automatically or by affiliate/successor provision
  Tracking only — no outreach needed

Not reviewed: [N] contracts
  Could not determine assignment mechanism — manual review required
```

Show tier 3 separately and prominently. A change of control clause may already
have been triggered on the close date, in which case the counterparty's
termination right may be running right now.

### Step 4: Generate status entries

For each contract, create a tracker entry with:
- All extracted fields (counterparty, type, value, mechanism, tier)
- Initial status: tier 4 → `no_action`; tier 3 → `coc_triggered`; tiers 1/2 → `consent_pending`; not_reviewed → `not_reviewed`
- pa_deadline populated for tier 1 from Required Consents schedule
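
The entry rules above can be sketched as follows. Assumptions: an untiered contract
is passed as `tier=None`, tier decides the status (so an unreviewed contract named
in the schedule starts as `consent_pending`), and schedule deadlines are keyed by
counterparty. `build_entry` and the sample data are hypothetical.

```python
from typing import Optional

# Initial status by tier; None is an assumed marker for not_reviewed contracts.
INITIAL_STATUS = {
    1: "consent_pending",
    2: "consent_pending",
    3: "coc_triggered",
    4: "no_action",
    None: "not_reviewed",
}


def build_entry(seq: int, extracted: dict, tier: Optional[int], deadlines: dict) -> dict:
    """Hypothetical helper: turn extracted fields into a tracker entry."""
    is_required = tier == 1
    return {
        "id": f"C-{seq:03d}",
        **extracted,  # counterparty, contract_type, annual_value, mechanism, ...
        "tier": tier,
        "required_consent": is_required,
        # Only tier 1 gets a PA deadline; assumed lookup by counterparty name.
        "pa_deadline": deadlines.get(extracted["counterparty"]) if is_required else None,
        "status": INITIAL_STATUS[tier],
    }


entry = build_entry(
    1,
    {"counterparty": "Example Vendor", "assignment_mechanism": "consent-required"},
    1,
    {"Example Vendor": "2025-04-15"},
)
print(entry["id"], entry["status"], entry["pa_deadline"])
# C-001 consent_pending 2025-04-15
```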

---

## Mode 3: Status Report

```
/corporate-legal:integration-management --report [--deal [code]]
```

Reads current tracker state. Produces:

```
[WORK-PRODUCT HEADER — per plugin config ## Outputs — differs by role; see `## Who's using this`]

> This status report is derived from the purchase agreement, diligence findings, and post-closing integration records. It inherits their privilege and confidentiality status — distribution beyond the privilege circle can waive privilege. Confirm the recipient list before sending.

INTEGRATION STATUS — [Deal code] / [Target]
[Date] — Day [N] post-close

━━━━━━━━━━━━━━━━━━━━━━━━━━━━━━━━━━━━━━━━

EXECUTIVE SUMMARY
[2-3 sentence paragraph: overall status, biggest risk, key win since last report]

━━━━━━━━━━━━━━━━━━━━━━━━━━━━━━━━━━━━━━━━

REQUIRED CONSENTS  [deadline: DATE — N days remaining]
  Obtained:        [N] of [total]  ████████░░  [%]
  In negotiation:  [N]
  Outreach sent:   [N]
  Not started:     [N]
  Refused:         [N] ⚠️

⚠️ AT RISK: [counterparty] — deadline in [N] days, no response to outreach
⚠️ REFUSED: [counterparty] — PA obligation not met; escalate to outside counsel

━━━━━━━━━━━━━━━━━━━━━━━━━━━━━━━━━━━━━━━━

CONTRACT ASSIGNMENT
  Tier 1 (Required Consents):   [N] complete / [N] in progress / [N] pending
  Tier 2 (Material contracts):  [N] complete / [N] in progress / [N] pending
  Tier 3 (CoC provisions):      [N] resolved / [N] outstanding ⚠️
  Tier 4 (Auto-assign):         [N] — no action required

━━━━━━━━━━━━━━━━━━━━━━━━━━━━━━━━━━━━━━━━

WORKPLAN — LEGAL OWNS
  🔴 OVERDUE ([N]):
    [item] — was due [date]

  ⏰ DUE THIS WEEK ([N]):
    [item] — due [date]

  ✅ COMPLETED SINCE LAST REPORT ([N]):
    [item] — completed [date]

━━━━━━━━━━━━━━━━━━━━━━━━━━━━━━━━━━━━━━━━

BLOCKERS & DECISIONS NEEDED
  [item] — blocked on: [description] — owner: [name]
  [item] — decision needed: [description] — recommend: [option]

━━━━━━━━━━━━━━━━━━━━━━━━━━━━━━━━━━━━━━━━

KEY DATES COMING UP
  [date] — [milestone / deadline]
  [date] — Rep survival expires — confirm no pending indemnification claims

━━━━━━━━━━━━━━━━━━━━━━━━━━━━━━━━━━━━━━━━
```
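
The computed parts of the report (the obtained bar and the overdue / due-this-week
split) can be sketched as below. Assumptions: percentages round down, "this week"
means a rolling seven days starting today, and `complete` or `deferred` items are
excluded. The function names and sample items are hypothetical.

```python
from datetime import date, timedelta


def obtained_line(consents: list, width: int = 10) -> str:
    """Hypothetical helper: render 'N of total', a block bar, and a percentage."""
    total = len(consents)
    obtained = sum(c["status"] == "obtained" for c in consents)
    # Integer division rounds down, so the bar is never full while items are open.
    filled = obtained * width // total if total else 0
    percent = obtained * 100 // total if total else 0
    bar = "\u2588" * filled + "\u2591" * (width - filled)
    return f"{obtained} of {total}  {bar}  {percent}%"


def bucket_workplan(items: list, today: date) -> dict:
    """Hypothetical helper: sort open legal-owns item ids by urgency."""
    buckets = {"overdue": [], "due_this_week": []}
    for item in items:
        if item["owner"] != "legal-owns" or not item["deadline"]:
            continue
        if item["status"] in ("complete", "deferred"):  # assumption
            continue
        due = date.fromisoformat(item["deadline"])
        if due < today:
            buckets["overdue"].append(item["id"])
        elif due < today + timedelta(days=7):  # assumption: rolling window
            buckets["due_this_week"].append(item["id"])
    return buckets


items = [
    {"id": "W-001", "owner": "legal-owns", "deadline": "2025-02-01", "status": "blocked"},
    {"id": "W-002", "owner": "legal-owns", "deadline": "2025-02-12", "status": "in_progress"},
    {"id": "W-003", "owner": "legal-owns", "deadline": "2025-02-01", "status": "complete"},
]
print(bucket_workplan(items, date(2025, 2, 10)))
# {'overdue': ['W-001'], 'due_this_week': ['W-002']}
```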

---

## Mode 4: Update

```
/corporate-legal:integration-management --update [--deal [code]]
```

**Manual update:** Attorney tells Claude what changed.

> "We got the Salesforce consent. Mark it obtained, assigned to [name], date today."
> "The entity rationalization decision is to merge. Update status and add the merger
> filing to Day 180."
> "[Counterparty] refused consent. Flag it and note we need outside counsel on
> whether this triggers a PA indemnification claim."

Claude updates the relevant tracker entry, recalculates any downstream status
(e.g., if all tier 1 consents are now obtained, flag the PA obligation as met),
and shows what changed.
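
A minimal sketch of that downstream check. The return labels and the function name
are hypothetical.

```python
def required_consents_state(consents: list) -> str:
    """Hypothetical helper: roll consent statuses up into one obligation flag."""
    statuses = {c["status"] for c in consents if c["required_consent"]}
    if not statuses:
        return "open"  # nothing loaded yet, so nothing can be called met
    if "refused" in statuses:
        return "at_risk"
    if statuses == {"obtained"}:
        return "met"
    return "open"


consents = [  # hypothetical tracker state
    {"id": "CON-001", "required_consent": True, "status": "obtained"},
    {"id": "CON-003", "required_consent": True, "status": "not_started"},
]
print(required_consents_state(consents))  # open
consents[1]["status"] = "obtained"        # apply the attorney's update
print(required_consents_state(consents))  # met
```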

**Upload update:** Workstream owner or outside counsel sends a status document.

> Upload the status update from [outside counsel / HR lead / corp dev team].
> I'll parse it and update the tracker.

Read the uploaded document. Match described items to tracker entries by
counterparty name or workplan item description. Update status fields.
Flag any items in the update that don't match an existing tracker entry; they
may be new items to add.
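
Counterparty names rarely match character for character across documents. A minimal
sketch of matching on a normalized name, where the suffix list, the rule that only a
unique match is accepted, and the function names are all assumptions.

```python
import re
from collections import defaultdict

# Assumption: a short, non-exhaustive list of entity suffixes to ignore.
SUFFIXES = {"inc", "llc", "ltd", "corp", "co"}


def normalize(name: str) -> str:
    """Hypothetical helper: casefold, drop punctuation and entity suffixes."""
    words = re.findall(r"\w+", name.casefold())
    return " ".join(w for w in words if w not in SUFFIXES)


def match_updates(updates: list, entries: list) -> tuple:
    """Return (matched pairs of entry id and update, updates flagged for review)."""
    index = defaultdict(list)
    for entry in entries:
        index[normalize(entry["counterparty"])].append(entry["id"])
    matched, flagged = [], []
    for update in updates:
        candidates = index.get(normalize(update["counterparty"]), [])
        # Zero candidates may be a new item; several are ambiguous. Flag both.
        if len(candidates) == 1:
            matched.append((candidates[0], update))
        else:
            flagged.append(update)
    return matched, flagged


entries = [{"id": "CON-003", "counterparty": "Salesforce"}]
updates = [  # hypothetical parsed status document
    {"counterparty": "Salesforce, Inc.", "status": "obtained"},
    {"counterparty": "Example Vendor LLC", "status": "outreach_sent"},
]
matched, flagged = match_updates(updates, entries)
print([entry_id for entry_id, _ in matched])  # ['CON-003']
print([u["counterparty"] for u in flagged])   # ['Example Vendor LLC']
```

Refusing ambiguous matches costs an extra question to the attorney, but avoids
marking the wrong consent as obtained when one counterparty has several entries.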

After any update, show:
```
Updated [N] items.

Changes:
  CON-003 Salesforce: not_started → obtained
  W-014 Entity rationalization: in_progress → complete

New flags:
  CON-007 [Counterparty]: refused — PA obligation may be unmet. Consider:
  outside counsel review of indemnification claim. ⚠️
```

---

## Mode 5: Export

```
/corporate-legal:integration-management --export [--format csv|table] [--section all|consents|contracts|workplan] [--deal [code]]
```

Produces a flat CSV or markdown table. Default: all sections, CSV.

CSV format — one row per item, section indicated by a `section` column.
Columns vary by section:

*Workplan:* id, phase, description, owner, workstream, priority, deadline, status, blocker

*Consents:* id, counterparty, contract_type, required_consent, pa_deadline, status, assigned_to, obtained_date, notes

*Contracts:* id, name, counterparty, contract_type, annual_value, assignment_mechanism, tier, required_consent, pa_deadline, status, assigned_to, notes

Export is the shareable format — suitable for outside counsel, corp dev, or a
board integration update.
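
Since columns vary by section, a single flat file needs one header that covers all
of them. A minimal sketch, assuming the header is the union of the section columns
and cells that don't apply are left blank; `flatten` and the sample items are
hypothetical. Cells still need the formula injection defense before they are written.

```python
# Column lists copied from the export spec.
COLUMNS = {
    "workplan": ["id", "phase", "description", "owner", "workstream",
                 "priority", "deadline", "status", "blocker"],
    "consents": ["id", "counterparty", "contract_type", "required_consent",
                 "pa_deadline", "status", "assigned_to", "obtained_date", "notes"],
    "contracts": ["id", "name", "counterparty", "contract_type", "annual_value",
                  "assignment_mechanism", "tier", "required_consent",
                  "pa_deadline", "status", "assigned_to", "notes"],
}


def flatten(sections: dict, section: str = "all") -> tuple:
    """Hypothetical helper: return (header, rows) with one row per item."""
    wanted = list(COLUMNS) if section == "all" else [section]
    header = ["section"]
    for name in wanted:
        # Assumption: union of columns, in first-seen order.
        header += [col for col in COLUMNS[name] if col not in header]
    rows = []
    for name in wanted:
        for item in sections.get(name, []):
            cells = {col: item.get(col) for col in COLUMNS[name]}
            cells["section"] = name
            # Missing and null values become empty cells.
            rows.append(["" if cells.get(col) is None else str(cells[col])
                         for col in header])
    return header, rows


data = {
    "workplan": [{"id": "W-001", "phase": "day_1", "status": "complete"}],
    "consents": [{"id": "CON-001", "counterparty": "Example Vendor"}],
}
header, rows = flatten(data)
print(len(header), len(rows))  # 21 2
```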

---

## What this skill does not do

- It does not manage business integration workstreams (IT, HR, finance, real
  estate). It tracks legal's touchpoints in those workstreams and flags when
  legal input is needed. Ownership stays with the business function.
- It does not draft the consent request letters or novation agreements — those
  are produced by the written-consent skill or by outside counsel.
- It does not advise on indemnification claims or PA breach. When a consent is
  refused or a deadline is missed, it flags the situation — the legal analysis
  of consequences is the attorney's call.
- It does not track earn-out performance. Earn-out milestones and payment dates
  appear in the tracker as reference dates with owner set to finance. The
  business drives the numbers.
- It does not read contracts in real time during status reporting. Contract
  status is what the attorney has updated in the tracker. The skill reads the
  tracker, not the contracts, at report time.

---

## Formula injection defense

Before writing any cell in Excel, Sheets, or CSV output, neutralize formula injection. Counterparty-sourced text (contract quotes, party names, registered agent data, CLM exports) is attacker-controlled. A cell starting with `=`, `+`, `-`, `@`, a tab (`\t`), a carriage return (`\r`), or a line feed (`\n`) will be interpreted as a formula or break the row structure.

- **Prefix with a single quote:** write `=SUM(A1:A10)` as `'=SUM(A1:A10)` so it is treated as text, not executed.
- **Applies to every cell that contains text sourced from a document, a tool result, or a user paste.** Column headers you control and computed values you produce are safe.
- **CSV: also escape embedded commas, double quotes, newlines** (RFC 4180 quoting).
- This is not optional. A spreadsheet your user opens in Excel that triggers a macro or exfiltrates data via DDE is a supply-chain attack on your user.
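
The rules above can be sketched for CSV output as follows, using Python's standard `csv` module for quoting. This assumes every body cell is untrusted and the header is yours; `neutralize` and `to_csv` are hypothetical names.

```python
import csv
import io

# Leading characters listed in this section.
TRIGGERS = ("=", "+", "-", "@", "\t", "\r", "\n")


def neutralize(cell: str) -> str:
    """Hypothetical helper: prefix a single quote when a cell starts with a trigger."""
    return "'" + cell if cell.startswith(TRIGGERS) else cell


def to_csv(header: list, rows: list) -> str:
    """Hypothetical helper: neutralize body cells, then let csv handle quoting."""
    buffer = io.StringIO()
    # The default dialect quotes commas, double quotes, and newlines, ending rows in CRLF.
    writer = csv.writer(buffer)
    writer.writerow(header)  # headers are controlled by the skill, so left as-is
    # Assumption: treat every body cell as untrusted.
    writer.writerows([neutralize(str(cell)) for cell in row] for row in rows)
    return buffer.getvalue()


print(neutralize("=SUM(A1:A10)"))  # '=SUM(A1:A10)
```

Treating every body cell as untrusted means a value like `-500` is also exported as text. Values you computed yourself can bypass `neutralize` if they need to stay numeric.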
