---
name: material-contract-schedule
description: >
  Build the material contracts disclosure schedule from diligence findings,
  applying the purchase agreement's Material Contract definition and formatting
  per the agreement's schedule format. Use when user says "build the contracts
  schedule", "disclosure schedule", "schedule 3.X", "material contracts list",
  or when drafting disclosure schedules.
argument-hint: "[purchase agreement path, or paste the Material Contract definition]"
---

# /material-contract-schedule

1. Load purchase agreement → Material Contract definition + schedule format.
2. Use the workflow below.
3. Apply definition to diligence findings. Flag edge cases.
4. Format per agreement. Consent overlay feeds closing checklist.

---

## Matter context

**Matter context.** Check `## Matter workspaces` in the practice-level CLAUDE.md. If `Enabled` is `✗` (the default for in-house users), skip the rest of this paragraph — skills use practice-level context and the matter machinery is invisible. If enabled and there is no active matter, ask: "Which matter is this for? Run `/corporate-legal:matter-workspace switch <slug>` or say `practice-level`." Load the active matter's `matter.md` for matter-specific context and overrides. Write outputs to the matter folder at `~/.claude/plugins/config/claude-for-legal/corporate-legal/matters/<matter-slug>/`. Never read another matter's files unless `Cross-matter context` is `on`.
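
A minimal sketch of that routing, assuming the `Enabled` and `Cross-matter context` settings have already been read from CLAUDE.md into booleans. The function names and the returned scope labels are hypothetical; only the folder path comes from the paragraph above.

```python
from pathlib import Path
from typing import Optional

BASE = Path("~/.claude/plugins/config/claude-for-legal/corporate-legal")


def resolve_scope(enabled: bool, active_matter: Optional[str]) -> tuple[str, Optional[Path]]:
    """Hypothetical helper: return (scope label, matter output folder if any)."""
    if not enabled:
        # Matter workspaces are off: use practice-level context only.
        return ("practice-level", None)
    if active_matter is None:
        # Enabled with no active matter: ask before doing anything else.
        return ("ask-user", None)
    # The "~" is left unexpanded; call .expanduser() before writing.
    return ("matter", BASE / "matters" / active_matter)


def may_read_matter(active: str, other: str, cross_matter_on: bool) -> bool:
    """Hypothetical helper: another matter's files are off limits by default."""
    return other == active or cross_matter_on
```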

---

## Purpose

The purchase agreement has a rep: "Schedule 3.X lists all Material Contracts." This skill builds that schedule from the diligence findings: it identifies which contracts are material under the agreement's definition and lists them in the format the agreement requires.

## Load context

- Purchase agreement draft — for the definition of "Material Contract" and the schedule format
- `~/.claude/plugins/config/claude-for-legal/corporate-legal/CLAUDE.md` → materiality thresholds (may differ from the agreement definition — use the agreement's)
- Diligence findings from diligence-issue-extraction — contract-level data

## Workflow

### Step 1: Get the definition

Pull the definition of "Material Contract" from the purchase agreement (PA); the PA definition controls. Deal structure (stock purchase, asset purchase, or merger) can change how a prong is interpreted, and regulated-industry overlays (healthcare, defense, financial services, telecom, government contracting) can add consent requirements that live outside the PA. If the deal involves any of those overlays, research the applicable anti-assignment or novation rules (for example, assignment and novation rules for federal government contracts, or sector-specific consent statutes) and cite the controlling rule.

Common prong categories to look for in the PA definition (this list is not a substitute for reading the PA, whose own list controls):

- Dollar-value threshold (annual or aggregate)
- Term length
- Change-of-control (CoC) or anti-assignment provision
- Exclusivity or non-compete
- Top N customer or supplier contracts
- Real property leases
- IP licenses (in-bound and out-bound)
- Related-party agreements
- Government contracts
- Contracts outside the ordinary course

The PA's definition is the test. Apply it mechanically — every contract that meets any prong in the PA's definition goes on the schedule.
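
A minimal sketch of the "any prong" test, showing that one match is enough. The three prongs, the $250,000 threshold, and all field and function names are hypothetical placeholders; replace them with the prongs the PA actually lists.

```python
from dataclasses import dataclass
from typing import Callable


@dataclass
class Contract:
    # Hypothetical fields; use whatever facts the PA's prongs turn on.
    name: str
    annual_value: int
    has_coc_clause: bool
    is_real_property_lease: bool


# Assumed prongs and threshold, for illustration only.
PRONGS: dict[str, Callable[[Contract], bool]] = {
    "annual value": lambda c: c.annual_value >= 250_000,
    "CoC provision": lambda c: c.has_coc_clause,
    "real property lease": lambda c: c.is_real_property_lease,
}


def prongs_met(contract: Contract) -> list[str]:
    """Return every prong the contract meets, in definition order."""
    return [label for label, test in PRONGS.items() if test(contract)]


def is_material(contract: Contract) -> bool:
    """A single matching prong puts the contract on the schedule."""
    return bool(prongs_met(contract))
```

Whether the comparison is `>=` or `>` depends on the PA's wording ("$X or more" versus "in excess of $X"), so check it against the text.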

### Step 2: Apply the definition to the findings

For each contract reviewed in diligence, record which prongs it meets and whether it goes on the schedule:

| Contract | Meets prong(s) | Include |
|---|---|---|
| [name] | [$X+ annual value; CoC provision] | Yes |
| [name] | [none] | No |

**Edge cases to flag for human decision:**
- Contract is $X-1 (just under threshold) but important to the business
- Contract meets a prong but is being terminated anyway
- Oral agreements or side letters that may or may not count
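
One way to keep the mechanical result separate from these edge cases is sketched here: flags ride alongside the Include column without changing it. The threshold, the 90% "just under" band, and all names are assumptions for illustration.

```python
from dataclasses import dataclass

THRESHOLD = 250_000  # Assumed; take the real figure from the PA.
NEAR_MISS_FLOOR = 225_000  # Assumed "just under" band: 90% of THRESHOLD.


@dataclass
class Finding:
    # Hypothetical shape of a contract-level diligence finding.
    name: str
    annual_value: int
    prongs: list[str]
    business_critical: bool = False
    being_terminated: bool = False
    oral_or_side_letter: bool = False


def triage(f: Finding) -> tuple[str, list[str]]:
    """Return the mechanical Include value plus flags for a human to decide."""
    include = "Yes" if f.prongs else "No"
    flags = []
    near_miss = NEAR_MISS_FLOOR <= f.annual_value < THRESHOLD
    if not f.prongs and near_miss and f.business_critical:
        flags.append("just under threshold")
    if f.prongs and f.being_terminated:
        flags.append("being terminated")
    if f.oral_or_side_letter:
        flags.append("oral agreement or side letter")
    return include, flags
```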

### Step 3: Gather schedule data

For each included contract, the schedule typically needs:

| Field | Source |
|---|---|
| Counterparty name | Contract |
| Contract title/type | Contract |
| Date | Contract |
| Term / expiration | Contract |
| Annual/total value | Contract or management data |
| Which materiality prong it meets | Step 2 analysis |
| Consent required for the deal | Diligence finding |
| Virtual data room (VDR) reference | Diligence inventory |

Pull from existing diligence extractions. If a field is missing, flag it — don't guess.
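
A minimal sketch of the missing-field check, assuming each extraction arrives as a dict. The key names are hypothetical stand-ins for the eight fields in the table.

```python
# Hypothetical keys, one per field in the table.
REQUIRED_FIELDS = (
    "counterparty", "title", "date", "term",
    "value", "prongs", "consent_required", "vdr_ref",
)


def missing_fields(record: dict) -> list[str]:
    """List fields to flag; nothing is filled in or defaulted."""
    missing = []
    for field in REQUIRED_FIELDS:
        value = record.get(field)
        # False ("no consent needed") and 0 are real answers, so only
        # None, an empty string, or an empty list counts as missing.
        if value is None or value == "" or value == []:
            missing.append(field)
    return missing
```

A plain truthiness test (`if not value`) would wrongly flag a recorded "no consent required" as a gap.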

### Step 4: Format per the agreement

Disclosure schedules usually take the form of a numbered list or a table, sometimes with sub-parts by contract type. Match the format of the other schedules in the draft agreement.

```markdown
## Schedule 3.[X] — Material Contracts

The following are the Material Contracts as of the date hereof:

### (a) Customer Contracts

1. [Agreement Title], dated [date], between [Target] and [Counterparty].
   [Brief description if the format calls for it.]
   [VDR: path]

2. [...]

### (b) Supplier Contracts

[...]

### (c) Real Property

[...]

[etc. — sub-parts per the agreement's definition structure]
```
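
If the agreement uses lettered sub-parts like the template above, rendering them could look like this sketch. The `Entry` fields and function name are hypothetical, the optional description line is omitted, and printing "None." under an empty sub-part is an assumed convention to confirm against the other schedules.

```python
from dataclasses import dataclass
from string import ascii_lowercase


@dataclass
class Entry:
    # Hypothetical fields mirroring the template's placeholders.
    title: str
    date: str
    counterparty: str
    vdr: str


def render_subparts(target: str, subparts: dict[str, list[Entry]]) -> str:
    """Render lettered sub-parts; numbering restarts in each one."""
    if len(subparts) > len(ascii_lowercase):
        raise ValueError("more sub-parts than single letters")
    lines: list[str] = []
    # Dict order should follow the order of the agreement's definition.
    for letter, (heading, entries) in zip(ascii_lowercase, subparts.items()):
        lines += [f"### ({letter}) {heading}", ""]
        if not entries:
            lines += ["None.", ""]  # Assumed convention for an empty sub-part.
        for n, e in enumerate(entries, start=1):
            lines.append(
                f"{n}. {e.title}, dated {e.date}, "
                f"between {target} and {e.counterparty}."
            )
            lines += [f"   [VDR: {e.vdr}]", ""]
    return "\n".join(lines)
```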

### Step 5: Consent tracking overlay

In a separate internal document (not in the schedule itself), track which scheduled contracts require consent.

> The consent overlay and any pre-delivery working draft of the schedule are derived from privileged diligence materials and inherit their privilege and confidentiality status, so distribution beyond the privilege circle can waive privilege. The schedule itself, once delivered as an exhibit to the executed PA, is a deal document and is not privileged; strip any internal annotations before delivery.

| Schedule # | Counterparty | Consent required | Status | Owner | Due |
|---|---|---|---|---|---|
| 3.X(a)(1) | [name] | Yes — CoC §12.2 | Requested | [name] | [date] |

This table is the input to closing-checklist.
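
A minimal sketch of splitting one working record into the internal overlay and the deliverable entry. The key names, the allow-list contents, and the "Not requested" default status are all assumptions; it is a drafting aid, not a substitute for reviewing the outgoing schedule.

```python
# Assumed allow-list: only these hypothetical keys may leave the privilege circle.
DELIVERABLE_KEYS = ("schedule_no", "title", "date", "counterparty", "vdr_ref")


def consent_overlay(records: list[dict]) -> list[dict]:
    """Internal view: one row per scheduled contract that needs consent."""
    return [
        {
            "schedule_no": r["schedule_no"],
            "counterparty": r["counterparty"],
            "consent_basis": r["consent_basis"],
            "status": r.get("status", "Not requested"),  # Assumed default.
            "owner": r.get("owner"),  # None means unassigned.
            "due": r.get("due"),
        }
        for r in records
        if r.get("consent_basis")
    ]


def deliverable_view(record: dict) -> dict:
    """External view: keep allow-listed keys and drop everything else."""
    return {k: record[k] for k in DELIVERABLE_KEYS if k in record}
```

An allow-list fails safe: an internal field added later stays out of the delivered schedule unless someone opts it in.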

## Cross-check

Before delivering, confirm that:

- Every contract that meets a prong is on the schedule (completeness)
- Every contract on the schedule meets at least one prong (no over-disclosure: it's a rep, not a data dump)
- The schedule is consistent with the other reps (a contract on Schedule 3.X that creates a lien should also be on the liens schedule)
- Every entry has a VDR cite so buyer's counsel can find the underlying doc
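
These four checks can be sketched as set differences, assuming each contract has a stable ID across the findings and the schedules. The parameter names and result keys are hypothetical, and the liens schedule stands in for any related rep.

```python
def cross_check(
    meets_prong: set[str],
    scheduled: set[str],
    creates_lien: set[str],
    liens_schedule: set[str],
    has_vdr_cite: set[str],
) -> dict[str, set[str]]:
    """Hypothetical helper: return the contract IDs failing each check."""
    return {
        # Meets a prong but is not on the schedule.
        "omitted": meets_prong - scheduled,
        # On the schedule without meeting any prong.
        "over_disclosed": scheduled - meets_prong,
        # Scheduled and creates a lien, but absent from the liens schedule.
        "missing_from_liens": (scheduled & creates_lien) - liens_schedule,
        # Scheduled with no VDR cite.
        "no_vdr_cite": scheduled - has_vdr_cite,
    }


def ready_to_deliver(issues: dict[str, set[str]]) -> bool:
    """True only when every check came back empty."""
    return not any(issues.values())
```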

## Handoffs

- **From diligence-issue-extraction:** Contract-level findings are the input.
- **To closing-checklist:** Consent items go on the checklist.

## What this skill does not do

- It doesn't decide the materiality definition — that's in the purchase agreement.
- It doesn't obtain consents — it tracks which ones are needed.
- It doesn't draft the rep — it populates the schedule the rep references.
