---
name: matter-workspace
description: >
  Manage matter workspaces — create, list, switch, close, or detach the active
  matter so multi-client practitioners keep one client's context separate from
  every other. Read by any substantive skill that needs to know what matter it's
  working in. Use when the user says "new matter", "switch matter", "list matters",
  "close matter", or wants to work at practice-level only.
argument-hint: "<new | list | switch | close | none> [slug]"
---

# /matter-workspace

Practitioners work across multiple clients and matters. A matter workspace keeps one client's or engagement's context separate from every other. This skill manages those workspaces.

## Subcommands

- `/corporate-legal:matter-workspace new <slug>` — create a new matter workspace, run a short intake, write `matter.md`
- `/corporate-legal:matter-workspace list` — list matters with status and active flag
- `/corporate-legal:matter-workspace switch <slug>` — set the active matter
- `/corporate-legal:matter-workspace close <slug>` — archive a matter (move to `~/.claude/plugins/config/claude-for-legal/corporate-legal/matters/_archived/`, never delete)
- `/corporate-legal:matter-workspace none` — detach from any active matter, work at practice-level only

## Instructions

1. Read `~/.claude/plugins/config/claude-for-legal/corporate-legal/CLAUDE.md` — confirm the `## Matter workspaces` section is populated. If `Enabled` is `✗`, tell the user: "Matter workspaces are off — you're configured as an in-house practice with one client, so the plugin works from practice-level context automatically. If you actually work across multiple clients, re-run `/corporate-legal:cold-start-interview --redo` and select a private-practice setting. Otherwise, you don't need `/matter-workspace` at all." Don't error — the disabled state is the expected one for in-house users.
2. If workspaces are enabled, follow the detailed steps under `## Subcommand logic`.
3. Dispatch on the first token of `$ARGUMENTS`:
   - `new` → run the intake interview, write `~/.claude/plugins/config/claude-for-legal/corporate-legal/matters/<slug>/matter.md`, seed `history.md` and `notes.md`.
   - `list` → enumerate `~/.claude/plugins/config/claude-for-legal/corporate-legal/matters/*/matter.md`, print a table, mark the active matter.
   - `switch` → update the `Active matter:` line in the practice-level CLAUDE.md.
   - `close` → log the close date in `history.md`, move `~/.claude/plugins/config/claude-for-legal/corporate-legal/matters/<slug>/` to `~/.claude/plugins/config/claude-for-legal/corporate-legal/matters/_archived/<slug>/`, and reset `Active matter:` if this was the active matter.
   - `none` → set `Active matter:` to `none — practice-level context only`.
4. Show the user what will change and get confirmation before writing.
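
The dispatch step can be sketched in Python to pin down the edge cases. This is an illustration only, not code the plugin ships. The function name is hypothetical.

```python
from typing import Optional

SUBCOMMANDS = {"new", "list", "switch", "close", "none"}
NEEDS_SLUG = {"new", "switch", "close"}


def parse_arguments(arguments: str) -> tuple[str, Optional[str]]:
    """Hypothetical helper: split $ARGUMENTS into (subcommand, slug)."""
    tokens = arguments.split()
    if not tokens or tokens[0] not in SUBCOMMANDS:
        raise ValueError("usage: <new | list | switch | close | none> [slug]")
    command = tokens[0]
    slug = tokens[1] if len(tokens) > 1 else None
    if command in NEEDS_SLUG and slug is None:
        raise ValueError(f"'{command}' needs a slug")
    return command, slug
```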

## Notes

- The skill never reads across matters unless `Cross-matter context` is `on` in the practice-level CLAUDE.md.
- Archiving is not deletion — closed matters remain readable for retention/conflicts purposes.
- Slugs are lowercase with hyphens. If a slug is reused across archived and active, the archived one is preserved under `_archived/<slug>/`.

---

Multi-client practitioners (private practice: solo, small firm, large firm) work across many matters. Context from one must not leak into another. This skill is the thin file-management layer that keeps them apart.

**Default state is off.** In-house users never need this; they run at practice level only. Matter workspaces turn on at cold-start for private-practice users, or by editing `## Matter workspaces` in the practice-level CLAUDE.md. If `Enabled` is `✗`, no subcommand runs; `/corporate-legal:matter-workspace` instead explains the disabled state and suggests `/corporate-legal:cold-start-interview --redo` for users who actually need matter isolation.

## Storage layout

All matter data lives under:

```
~/.claude/plugins/config/claude-for-legal/corporate-legal/
├── CLAUDE.md                       # practice-level profile
└── matters/
    ├── <slug>/
    │   ├── matter.md               # client, counterparty, matter type, key facts, overrides
    │   ├── history.md              # dated log of events, decisions, drafts, reviews
    │   ├── notes.md                # free-form working notes
    │   └── outputs/                # skill outputs for this matter (optional subfolder)
    └── _archived/
        └── <slug>/                 # closed matters — readable but not active
```

Slugs are lowercase with hyphens. Examples: `acme-msa-2026`, `zenith-renewal`, `vendor-xyz-nda`.
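
A minimal sketch of the slug rule and the two folder locations, with digits allowed (as in `acme-msa-2026`). The regex and the `matter_dir` helper are hypothetical.

```python
import re
from pathlib import Path

# Lowercase letters, digits, and hyphens.
SLUG = re.compile(r"[a-z0-9-]+")


def matter_dir(root: Path, slug: str, archived: bool = False) -> Path:
    """Hypothetical helper: map a slug to its folder under matters/."""
    if SLUG.fullmatch(slug) is None:
        raise ValueError(f"invalid slug: {slug!r}")
    base = root / "matters"
    return base / "_archived" / slug if archived else base / slug
```

A strict pattern also rejects `_archived` and values such as `../other`, so a slug cannot collide with the archive folder or point outside `matters/`.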

## Active matter is in the practice CLAUDE.md

The `Active matter:` line under `## Matter workspaces` in the practice-level CLAUDE.md is the single source of truth. Switching a matter edits that line. No separate state file.
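
Reading and rewriting that one line might look like the sketch below. It assumes the line is unformatted, starts at column one, and appears only once in the file; `get_active` and `set_active` are hypothetical names.

```python
import re
from typing import Optional

# \u2014 is the dash in the documented "none" value.
NONE_VALUE = "none \u2014 practice-level context only"
# Assumption: a plain "Active matter: <value>" line, present once in the file.
ACTIVE_LINE = re.compile(r"^Active matter:[ \t]*(.*)$", re.M)


def get_active(claude_md: str) -> Optional[str]:
    """Hypothetical helper: return the active slug, or None when detached."""
    match = ACTIVE_LINE.search(claude_md)
    if match is None:
        raise ValueError("no 'Active matter:' line found")
    value = match.group(1).strip()
    return None if value == NONE_VALUE else value


def set_active(claude_md: str, slug: Optional[str]) -> str:
    """Hypothetical helper: return the text with only that line changed."""
    value = NONE_VALUE if slug is None else slug
    updated, count = ACTIVE_LINE.subn(
        lambda _: f"Active matter: {value}", claude_md, count=1
    )
    if count == 0:
        raise ValueError("no 'Active matter:' line found")
    return updated
```

With a single line as the state, there is no second file that could disagree with the practice profile.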

## Subcommand logic

### `new <slug>`

1. Confirm that neither `matters/<slug>/` nor `matters/_archived/<slug>/` already exists. If either does, ask the user to pick a different slug.
2. Run the intake interview:
   - **Client** (the party we represent, or the internal business unit if in-house)
   - **Counterparty** (the other side — may be multiple)
   - **Matter type** (read the plugin's practice profile for typical categories; for corporate-legal: M&A buy-side | M&A sell-side | financing | board matter | entity reorg | integration project | other)
   - **Confidentiality level** (standard | heightened | clean-team; heightened calls for extra care when cross-matter context is on)
   - **Key facts** (2–5 sentences: what this matter is about, who the stakeholders are, what's at stake)
   - **Matter-specific overrides to the practice playbook** (e.g., "client requires a 24-month limitation-of-liability (LoL) cap, not 12", "counterparty is a strategic partner, so use a relationship-preserving tone")
   - **Related matters** (slugs of any connected matters)
3. Write `matters/<slug>/matter.md` using the template below.
4. Seed `matters/<slug>/history.md` with a single "Opened" entry.
5. Create an empty `matters/<slug>/notes.md`.
6. Do **not** auto-switch to the new matter. Ask: "Want to switch to `<slug>` now? (`/corporate-legal:matter-workspace switch <slug>`)"
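
The file-handling part of these steps can be sketched as follows, assuming the intake answers have already been rendered into the two text arguments, the slug is valid, and the user has confirmed the write. `create_matter` and its parameters are hypothetical.

```python
from pathlib import Path


def create_matter(root: Path, slug: str, matter_md: str, history_md: str) -> Path:
    """Hypothetical helper: create the folder and its three files."""
    matters = root / "matters"
    target = matters / slug
    # A slug must be unused in both the active and the archived locations.
    if target.exists() or (matters / "_archived" / slug).exists():
        raise FileExistsError(f"slug already used: {slug}")
    target.mkdir(parents=True)
    # Assumption: both texts were already filled in from the templates.
    (target / "matter.md").write_text(matter_md, encoding="utf-8")
    (target / "history.md").write_text(history_md, encoding="utf-8")
    (target / "notes.md").touch()  # starts empty
    return target
```

The function never opens CLAUDE.md, which is how it honors the no-auto-switch rule.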

### `list`

Enumerate `matters/*/matter.md`. Read each file's front-matter or first few lines to extract status. Print a table:

| Slug | Client | Matter type | Status | Opened | Active |
|---|---|---|---|---|---|

Mark the currently active matter with `*`. If any archived matters exist, list `_archived/*` under a separate "Archived" heading.
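
One way to build that table, assuming each `matter.md` follows the template's `**Label:** value` lines and `## Matter type` heading. All helper names are hypothetical.

```python
import re
from pathlib import Path
from typing import Optional

HEADER = (
    "| Slug | Client | Matter type | Status | Opened | Active |\n"
    "|---|---|---|---|---|---|"
)


def first_match(pattern: str, text: str) -> str:
    """Hypothetical helper: return capture group 1, or '?' if absent."""
    match = re.search(pattern, text, re.M)
    return match.group(1).strip() if match else "?"


def field(text: str, label: str) -> str:
    # Assumption: fields use the template's "**Label:** value" form.
    return first_match(rf"^\*\*{re.escape(label)}:\*\*[ \t]*(.*)$", text)


def table(folder: Path, active: Optional[str]) -> str:
    rows = [HEADER]
    # "*/matter.md" matches one level only, so it skips _archived/<slug>/.
    for path in sorted(folder.glob("*/matter.md")):
        text, slug = path.read_text(encoding="utf-8"), path.parent.name
        cells = [
            slug,
            field(text, "Client"),
            first_match(r"^## Matter type\s+([^#\s].*)$", text),
            field(text, "Status"),
            field(text, "Opened"),
            "*" if slug == active else "",
        ]
        rows.append("| " + " | ".join(cells) + " |")
    return "\n".join(rows)


def list_matters(root: Path, active: Optional[str]) -> str:
    """Hypothetical helper: active table, plus an Archived table if needed."""
    matters = root / "matters"
    output = table(matters, active)
    archive = matters / "_archived"
    if archive.is_dir() and any(archive.glob("*/matter.md")):
        output += "\n\n### Archived\n\n" + table(archive, None)
    return output
```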

### `switch <slug>`

1. Confirm `matters/<slug>/matter.md` exists. If not, offer `/corporate-legal:matter-workspace new <slug>`.
2. Edit the `Active matter:` line in the practice-level CLAUDE.md to `Active matter: <slug>`.
3. Show the user the `matter.md` summary so they can confirm they're on the right matter.
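
These three steps might be sketched as below. It assumes a validated slug, a confirmed write, a plain `Active matter:` line, and that the "summary" is the header block above the template's first `---` divider. `switch_matter` is a hypothetical name.

```python
import re
from pathlib import Path


def switch_matter(root: Path, slug: str) -> str:
    """Hypothetical helper: set the active matter and return its summary."""
    matter_md = root / "matters" / slug / "matter.md"
    if not matter_md.is_file():
        raise FileNotFoundError(
            f"no such matter; try /corporate-legal:matter-workspace new {slug}"
        )
    profile = root / "CLAUDE.md"
    # Assumption: one plain "Active matter:" line in the profile.
    updated, count = re.subn(
        r"^Active matter:.*$",
        lambda _: f"Active matter: {slug}",
        profile.read_text(encoding="utf-8"),
        count=1,
        flags=re.M,
    )
    if count == 0:
        raise ValueError("no 'Active matter:' line found")
    profile.write_text(updated, encoding="utf-8")
    # Assumption: the summary is everything above the first divider.
    return matter_md.read_text(encoding="utf-8").split("\n---\n", 1)[0]
```

A closed matter fails the existence check, since its files live under `_archived/` rather than `matters/<slug>/`.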

### `close <slug>`

1. Confirm `matters/<slug>/` exists.
2. Add a "Closed" entry with today's date to `matters/<slug>/history.md`, above the existing entries (the log is most recent first).
3. Move `matters/<slug>/` → `matters/_archived/<slug>/`.
4. If the closed matter was the active matter, set `Active matter:` to `none — practice-level context only`.
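
A sketch of the same sequence, assuming a validated slug, a confirmed write, a plain `Active matter:` line, and a `history.md` that keeps the seed's `---` divider. The `close_matter` name and the "Matter closed" heading text are hypothetical.

```python
import re
import shutil
from datetime import date
from pathlib import Path


def close_matter(root: Path, slug: str, today: date) -> Path:
    """Hypothetical helper: log, archive, and detach if the matter was active."""
    source = root / "matters" / slug
    target = root / "matters" / "_archived" / slug
    if not source.is_dir():
        raise FileNotFoundError(f"no such matter: {slug}")
    if target.exists():
        # shutil.move would nest source inside an existing directory.
        raise FileExistsError(f"already archived: {slug}")

    # Newest entry goes directly under the divider (heading text is assumed).
    history = source / "history.md"
    head, divider, rest = history.read_text(encoding="utf-8").partition("\n---\n")
    entry = f"\n## {today.isoformat()} \u2014 Matter closed\n"
    history.write_text(head + divider + entry + rest, encoding="utf-8")

    target.parent.mkdir(exist_ok=True)
    shutil.move(str(source), str(target))

    # The pattern matches only when this slug is the active matter.
    profile = root / "CLAUDE.md"
    updated = re.sub(
        rf"^Active matter:[ \t]*{re.escape(slug)}[ \t]*$",
        "Active matter: none \u2014 practice-level context only",
        profile.read_text(encoding="utf-8"),
        flags=re.M,
    )
    profile.write_text(updated, encoding="utf-8")
    return target
```

Logging before the move means the archived folder already carries its close date.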

### `none`

Confirm with the user, then set `Active matter:` in the practice-level CLAUDE.md to `none — practice-level context only`.
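
This is the smallest write the skill makes, so it is a convenient place to sketch the confirm-before-writing rule. The `detach` function and its `confirm` callback are hypothetical, the plain `Active matter:` line is assumed, and a unified diff is just one way to present the change.

```python
import difflib
import re
from pathlib import Path
from typing import Callable


def detach(profile: Path, confirm: Callable[[str], bool]) -> bool:
    """Hypothetical helper: return True only if the file was rewritten."""
    before = profile.read_text(encoding="utf-8")
    # Assumption: one plain "Active matter:" line in the profile.
    after = re.sub(
        r"^Active matter:.*$",
        "Active matter: none \u2014 practice-level context only",
        before,
        count=1,
        flags=re.M,
    )
    if after == before:
        return False  # already detached, or the line is missing
    diff = "".join(
        difflib.unified_diff(
            before.splitlines(keepends=True),
            after.splitlines(keepends=True),
            fromfile="CLAUDE.md",
            tofile="CLAUDE.md (proposed)",
        )
    )
    if not confirm(diff):  # nothing is written unless the user agrees
        return False
    profile.write_text(after, encoding="utf-8")
    return True
```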

## `matter.md` template

```markdown
[WORK-PRODUCT HEADER — per plugin config ## Outputs — differs by role; see `## Who's using this` in the practice-level CLAUDE.md]

# Matter: [Client] — [short description]

**Slug:** [slug]
**Opened:** [YYYY-MM-DD]
**Status:** active
**Confidentiality:** [standard / heightened / clean-team]

---

## Parties

**Client:** [name]
**Counterparty:** [name(s)]

## Matter type

[vendor MSA | customer agreement | NDA | SaaS subscription | amendment | renewal | other — with one-line rationale]

## Key facts

[2–5 sentences. What this matter is about. Who the stakeholders are. What's at stake. What makes it different from the default playbook.]

## Matter-specific overrides

*Any deviation from the practice-level playbook that applies to this matter and only this matter.*

- [e.g., "LoL cap: client requires 24 months, not house standard 12."]
- [e.g., "Tone: relationship-preserving — counterparty is a strategic partner."]
- [e.g., "Governing law: must be English law, not Delaware."]

## Related matters

- [slug — one line why related]

## Notes on confidentiality

[If heightened or clean-team, describe why. Who may see matter files. Whether cross-matter context is permissible even if globally on.]
```
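
Fixed headings make the template easy for a substantive skill to consume. As a sketch, the matter-specific overrides could be pulled out like this, assuming one override per `- ` bullet and that unfilled placeholders still start with `[e.g.`. The `overrides` helper is hypothetical.

```python
def overrides(matter_md: str) -> list[str]:
    """Hypothetical helper: bullets under '## Matter-specific overrides'."""
    found, inside = [], False
    for line in matter_md.splitlines():
        if line.startswith("## "):
            # Each H2 either opens the target section or ends it.
            inside = line.strip() == "## Matter-specific overrides"
        elif inside and line.startswith("- ") and not line.startswith("- [e.g."):
            # Assumption: one single-line override per bullet.
            found.append(line[2:].strip())
    return found
```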

## `history.md` seed

```markdown
# History: [Client] — [short description]

Append-only event log. Most recent at top.

---

## [YYYY-MM-DD] — Matter opened

Intake completed. Slug: `[slug]`. Status: active.
[Any initial context worth preserving beyond matter.md — e.g., "Opened in response to inbound MSA draft from [counterparty]."]
```
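
"Append-only" with "most recent at top" means a new entry goes between the divider and the existing entries, and existing text is never edited. A minimal sketch, assuming the seed's first `---` line marks where entries begin; `add_entry` is a hypothetical name.

```python
from datetime import date

DIVIDER = "\n---\n"  # assumption: the first divider separates header and entries


def add_entry(history_md: str, day: date, title: str, detail: str) -> str:
    """Hypothetical helper: insert a new entry above all existing ones."""
    head, divider, entries = history_md.partition(DIVIDER)
    if not divider:
        raise ValueError("history.md is missing its divider")
    # \u2014 is the dash used in the seed's entry heading.
    entry = f"\n## {day.isoformat()} \u2014 {title}\n\n{detail}\n"
    return head + divider + entry + entries
```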

## Cross-matter context

The practice-level CLAUDE.md has a `Cross-matter context:` flag. When it's `off` (the default), a skill working in matter A **never reads** files in `matters/B/` for any other `B`. Period. This is the confidentiality guarantee the setting exists to provide.

When it's `on`, a skill may read files across matter folders only when the user explicitly asks it to (e.g., "compare our position on liability caps across the last five vendor matters"). Even when `on`, the default is to load only the active matter unless the user asks for a cross-matter view.
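
The two rules reduce to a small access check for a substantive skill's reads. This sketch uses hypothetical names, assumes archived matters count as "other" matters, and does not model any per-matter limit recorded under `## Notes on confidentiality`.

```python
from pathlib import Path
from typing import Optional


def may_read(
    root: Path,
    path: Path,
    active: Optional[str],
    cross_matter_on: bool,
    user_asked: bool,
) -> bool:
    """Hypothetical helper: may a skill in the active matter read this path?"""
    matters = (root / "matters").resolve()
    target = path.resolve()  # collapses ".." before any comparison
    if not target.is_relative_to(matters):
        return True  # not matter data, e.g. the practice-level CLAUDE.md
    if active is not None and target.is_relative_to(matters / active):
        return True  # inside the active matter
    # Any other matter (assumed to include _archived/) needs both conditions.
    return cross_matter_on and user_asked
```

Resolving the path first matters: without it, `matters/A/../B/notes.md` would look like part of matter A.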

## What this skill does not do

- **Run a conflicts check.** Conflicts are the job of the practitioner or firm; the intake captures only what the user declares.
- **Enforce retention.** Closing archives a matter; it does not delete. Retention policy is out of scope.
- **Auto-route outputs.** The substantive skill decides where to write; this skill tells it *which folder* is active, not what to put in it.
- **Decide whether cross-matter access is appropriate.** It reads the flag and obeys it.
