# Excel Output Spec

The Excel file is the deliverable most deal teams will actually open. Get it right.

## If Claude in Excel / Office agent is available

Build the workbook directly in Excel via the Office agent. This is the preferred path because it preserves formatting, keeps the reviewer in the tool they already use, and supports the cell-comment pattern natively.

## If not, use openpyxl

Check with `python3 -c "import openpyxl"`. If not installed, offer to install (`pip3 install openpyxl`) or fall back to CSV.
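
The same check can run in-process. This is a minimal sketch that swaps the shell one-liner for the standard library's `importlib.util.find_spec`. The function name `pick_output_format` and its return values are hypothetical.

```python
import importlib.util


def pick_output_format(module_name="openpyxl"):
    """Hypothetical helper: "xlsx" if the module can be found, else "csv"."""
    # find_spec locates a top-level module without importing it.
    if importlib.util.find_spec(module_name) is not None:
        return "xlsx"
    return "csv"
```

On a `"csv"` result, offer the install first and fall back only if the user declines.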

## Workbook structure

**Sheet 1: `Review`** (the main grid)
- Row 1: Work-product header (merged cell, the header from plugin config `## Outputs`)
- Row 2: Column labels
- Row 3+: One row per document
- Column A: Document name / path
- Columns B onward: one group of columns per schema column, in schema order, starting with the data column
- After every data column, a hidden `_source` column with `[quote] | [location]`
- Cell comment on each data cell = the quote and location (so they surface on hover even with `_source` hidden)
- Cell fill by state: no fill = `answered`, `#FFF2CC` (light yellow) = `unclear` or `needs_review`, `#EFEFEF` (light gray) = `not_present`
- A `Verified` column after each group of [data + _source]: blank by default. The reviewer fills it. Dropdown validation: `✓`, `✗`, `?`.
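
One way to lay out this sheet with openpyxl is sketched here. The helper names (`safe`, `write_review`), the input dict shapes, the `<id>_source` header text, the comment author string, and the sample data are all assumptions, not part of this spec.

```python
from openpyxl import Workbook
from openpyxl.comments import Comment
from openpyxl.styles import Alignment, PatternFill
from openpyxl.utils import get_column_letter
from openpyxl.worksheet.datavalidation import DataValidation

# `answered` has no entry, so it gets no fill.
FILLS = {"unclear": "FFF2CC", "needs_review": "FFF2CC", "not_present": "EFEFEF"}


def safe(text):
    """Hypothetical helper: prefix formula-trigger text with a single quote."""
    text = "" if text is None else str(text)
    triggers = ("=", "+", "-", "@", "\t", "\r", "\n")
    return "'" + text if text.startswith(triggers) else text


def write_review(ws, header, schema, rows):
    """Hypothetical helper. Assumed shapes: schema = [{id, label}],
    rows = [{name, cells: {id: {state, value, quote, location}}}]."""
    ws.title = "Review"
    # Row 1 is the only merged range: Document plus three columns per group.
    ws.cell(row=1, column=1, value=header)
    ws.merge_cells(start_row=1, start_column=1,
                   end_row=1, end_column=1 + 3 * len(schema))
    ws.cell(row=2, column=1, value="Document")

    verified = DataValidation(type="list", formula1='"✓,✗,?"', allow_blank=True)
    ws.add_data_validation(verified)

    for i, col in enumerate(schema):
        c = 2 + 3 * i  # data at c, _source at c + 1, Verified at c + 2
        ws.cell(row=2, column=c, value=col["label"])
        ws.cell(row=2, column=c + 1, value=col["id"] + "_source")  # assumed label
        ws.cell(row=2, column=c + 2, value="Verified")
        ws.column_dimensions[get_column_letter(c + 1)].hidden = True

    for r, doc in enumerate(rows, start=3):
        ws.cell(row=r, column=1, value=safe(doc["name"]))
        for i, col in enumerate(schema):
            c = 2 + 3 * i
            result = doc["cells"][col["id"]]
            cell = ws.cell(row=r, column=c, value=safe(result["value"]))
            cell.alignment = Alignment(wrap_text=True, vertical="top")
            color = FILLS.get(result["state"])
            if color:
                cell.fill = PatternFill(fill_type="solid", fgColor=color)
            if result["quote"]:
                source = f"{result['quote']} | {result['location']}"
                ws.cell(row=r, column=c + 1, value=safe(source))
                cell.comment = Comment(source, "tabular-review")  # assumed author
            # Verified stays blank; only the dropdown is attached.
            verified.add(ws.cell(row=r, column=c + 2))


# Hypothetical sample data.
wb = Workbook()
write_review(
    wb.active,
    "Example header",
    [{"id": "law", "label": "Governing law"}],
    [{"name": "example.pdf", "cells": {"law": {
        "state": "unclear", "value": "=1+1",
        "quote": "example quote", "location": "p. 1"}}}],
)
```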

**Sheet 2: `Flags`**
- One row per cell flagged as `unclear` or `needs_review`
- Columns: Document, Column, State, Value (if any), Quote, Location, Note
- This is the verification work queue. Sort by column so the reviewer can batch similar judgments.
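
A minimal sketch of building the queue, assuming "sort by column" means schema order. The name `flag_rows` and the input dict shapes are hypothetical.

```python
FLAG_STATES = {"unclear", "needs_review"}
FLAG_HEADER = ["Document", "Column", "State", "Value", "Quote", "Location", "Note"]


def flag_rows(schema, rows):
    """Hypothetical helper. Assumed shapes: schema = [{id, label}],
    rows = [{name, cells: {id: {state, value, quote, location, note}}}]."""
    out = [list(FLAG_HEADER)]
    # Looping over columns first groups the queue by column, in schema order.
    for col in schema:
        for doc in rows:
            result = doc["cells"][col["id"]]
            if result["state"] in FLAG_STATES:
                details = [result.get(key) or ""
                           for key in ("value", "quote", "location", "note")]
                out.append([doc["name"], col["label"], result["state"], *details])
    return out
```

These rows still carry document-sourced text, so neutralize them (see "Formula injection defense") before writing them to the sheet.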

**Sheet 3: `_schema`**
- The column definitions from `.review-schema.yaml`, one row per column: id, label, type, options, prompt
- Makes the file self-documenting. A partner who opens it six months later can see exactly what was asked.
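
A sketch of flattening the definitions into sheet rows. It assumes `.review-schema.yaml` has already been parsed into a list of dicts and that `options` is a list. The name `schema_rows` and the `; ` separator are illustrative choices.

```python
SCHEMA_FIELDS = ["id", "label", "type", "options", "prompt"]


def schema_rows(columns):
    """Hypothetical helper: a header row plus one row per column definition."""
    rows = [list(SCHEMA_FIELDS)]
    for col in columns:
        row = []
        for field in SCHEMA_FIELDS:
            value = col.get(field)
            if isinstance(value, list):
                # Assumed separator; a cell holds one scalar, not a list.
                value = "; ".join(str(item) for item in value)
            row.append("" if value is None else value)
        rows.append(row)
    return rows
```

The join is needed because openpyxl rejects a Python list as a cell value.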

**Sheet 4: `_summary`**
- Document count, column count, run date
- Per-column counts of answered / not_present / unclear / needs_review
- List of columns the normalization pass flagged
- The verification reminder text
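
The per-column counts can be sketched as follows. The name `state_counts` and the input dict shapes are assumptions, as is the choice to fail on an unrecognized state.

```python
from collections import Counter

STATES = ("answered", "not_present", "unclear", "needs_review")


def state_counts(schema, rows):
    """Hypothetical helper. Assumed shapes: schema = [{id, label}],
    rows = [{cells: {id: {state}}}]."""
    table = [["Column", *STATES]]
    for col in schema:
        counts = Counter(doc["cells"][col["id"]]["state"] for doc in rows)
        unknown = set(counts) - set(STATES)
        if unknown:
            # Assumed policy: raise an error instead of dropping cells from the totals.
            raise ValueError(f"unknown states in {col['id']}: {sorted(unknown)}")
        # Counter returns 0 for states that never occur.
        table.append([col["label"], *(counts[state] for state in STATES)])
    return table
```

Because unknown states raise an error, each row's four counts add up to the document count.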

## What not to do

- Do not write a confidence percentage column. A reviewer cannot check a percentage against the document. The state and the quote are the signal.
- Do not truncate quotes to fit a cell. Wrap the text or put the full quote in the comment.
- Do not merge cells in the data region. Lawyers will sort and filter.
- Do not write the table without the `_schema` and `_summary` sheets. The self-documentation is what makes the file trustworthy.
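
Three of these four rules can be checked mechanically before saving. This is a minimal sketch with openpyxl. The name `layout_problems`, the message strings, and the header keyword match are assumptions.

```python
from openpyxl import Workbook


def layout_problems(wb):
    """Hypothetical pre-save check; returns a list of rule violations."""
    problems = [f"missing sheet: {name}"
                for name in ("_schema", "_summary") if name not in wb.sheetnames]
    ws = wb["Review"]
    # Only the row 1 work-product header may be merged.
    problems += [f"merged cells: {rng.coord}"
                 for rng in ws.merged_cells.ranges if rng.max_row > 1]
    # Assumed heuristic: a keyword match on the row 2 column labels.
    problems += [f"confidence column: {cell.coordinate}"
                 for cell in ws[2] if "confidence" in str(cell.value or "").lower()]
    return problems


# Hypothetical workbook that breaks all three checked rules.
wb = Workbook()
ws = wb.active
ws.title = "Review"
ws["B2"] = "Confidence %"
ws.merge_cells("A3:A4")
found = layout_problems(wb)
```

Quote truncation is not detectable this way; it has to be compared against the extracted quote.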


## Formula injection defense

Before writing any cell in Excel, Sheets, or CSV output, neutralize formula injection. Counterparty-sourced text (contract quotes, party names, registered agent data, CLM exports) is attacker-controlled. A cell starting with `=`, `+`, `-`, `@`, a tab (`\t`), a carriage return (`\r`), or a line feed (`\n`) can be interpreted as a formula or break the row structure.

- **Prefix with a single quote:** `'=SUM(A1:A10)` → `=SUM(A1:A10)` (displayed as text, not executed)
- **Applies to every cell that contains text sourced from a document, a tool result, or a user paste.** Column headers you control and computed values you produce are safe.
- **CSV: also escape embedded commas, double quotes, newlines** (RFC 4180 quoting).
- This is not optional. A spreadsheet that triggers a macro or exfiltrates data via DDE when your user opens it in Excel is a supply-chain attack on that user.
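
A minimal sketch of both steps for the CSV path, using only the standard library. The names `neutralize` and `to_csv` are hypothetical, and quoting every field (`csv.QUOTE_ALL`) is a choice made here, not a requirement of this spec.

```python
import csv
import io

TRIGGERS = ("=", "+", "-", "@", "\t", "\r", "\n")


def neutralize(value):
    """Hypothetical helper: prefix trigger-leading strings with a single quote."""
    # Non-strings, such as numbers you computed, pass through unchanged.
    if isinstance(value, str) and value.startswith(TRIGGERS):
        return "'" + value
    return value


def to_csv(rows):
    """Hypothetical helper: neutralize each cell, then apply RFC 4180 quoting."""
    buffer = io.StringIO(newline="")
    # The default dialect doubles embedded quotes and ends each row with CRLF.
    writer = csv.writer(buffer, quoting=csv.QUOTE_ALL)
    for row in rows:
        writer.writerow([neutralize(value) for value in row])
    return buffer.getvalue()
```

Both steps are needed. CSV quoting keeps the row structure intact, but Excel strips the surrounding double quotes on import and still evaluates a leading `=`.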

