# Google Sheets Output Spec

For teams on Google Workspace. Same structure as the Excel output, different mechanics. If both Excel and Sheets paths are available, ask the user which they prefer — don't guess from your environment.

## How to write it

Three paths, in order of preference:

1. **Google Sheets MCP** (if a `gdrive` or `gsheets` MCP with write/create capability is connected). Create the spreadsheet, write the sheets, set formatting via the API.
2. **Google Sheets API via ADC** (if the user has `gcloud auth application-default login --enable-gdrive-access` set up and Python `google-api-python-client` available). Use `sheets.spreadsheets().create()` and `batchUpdate` for formatting.
3. **Fallback: CSV + manual import.** Write the CSVs, tell the user to import to Sheets. Also write a `format-instructions.md` so they can apply the color coding and data validation manually.

Do not assume write access you haven't verified. Check first; fall back gracefully.
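
A minimal sketch of that check-then-fall-back order. It treats a successful create call as the proof of write access, because having credentials does not mean they can write. The helper names (`create_via_adc`, `choose_path`), the `mcp_create` callable standing in for the MCP tool, and the OAuth scope are assumptions.

```python
# Assumption: this scope is enough to create a spreadsheet.
SCOPES = ["https://www.googleapis.com/auth/spreadsheets"]
SHEET_TITLES = ["Review", "Flags", "_schema", "_summary"]


def create_via_adc(title):
    """Hypothetical helper: create the workbook via ADC; return its ID or None."""
    try:
        import google.auth
        from google.auth.exceptions import GoogleAuthError
        from googleapiclient.discovery import build
        from googleapiclient.errors import HttpError
    except ImportError:
        return None  # client libraries are not installed
    body = {
        "properties": {"title": title},
        "sheets": [{"properties": {"title": t}} for t in SHEET_TITLES],
    }
    try:
        creds, _ = google.auth.default(scopes=SCOPES)
        sheets = build("sheets", "v4", credentials=creds)
        created = sheets.spreadsheets().create(
            body=body, fields="spreadsheetId"
        ).execute()
    except (GoogleAuthError, HttpError):
        return None  # no credentials, or credentials without write access
    return created["spreadsheetId"]


def choose_path(title, mcp_create=None, adc_create=create_via_adc):
    """Hypothetical helper: try each path in order; return (path, spreadsheet_id).

    mcp_create is an assumed callable that returns an ID, or None on failure.
    """
    for name, create in (("mcp", mcp_create), ("api", adc_create)):
        if create is None:
            continue  # this path is not connected
        spreadsheet_id = create(title)
        if spreadsheet_id:
            return name, spreadsheet_id
    return "csv", None  # fall back to CSV + format-instructions.md
```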

## Workbook structure

Mirror the Excel spec exactly — same sheets, same semantics, Sheets-native mechanics:

**Sheet: `Review`** (the main grid)
- Row 1: Work-product header (merged cell)
- Row 2: Column labels
- Row 3+: One row per document
- Column A: Document name / link (if source docs are in Drive, hyperlink to the file — this is a Sheets advantage over Excel)
- Columns B onward: one per schema column
- **Source quotes go in cell notes**, not comments: notes are persistent annotations, while comments are collaboration threads. Notes surface on hover and export to `.xlsx` as comments.
- Cell fill by state: default fill for `answered`, light yellow for `unclear` or `needs_review`, light gray for `not_present`. Use `repeatCell` with `userEnteredFormat.backgroundColor` in `batchUpdate`.
- A `Verified` column after each group: blank by default, data validation dropdown `✓ | ✗ | ?` via `setDataValidation`.
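
The `Review` mechanics above can be sketched as `batchUpdate` request builders for the merged header, the note and fill on a data cell, and the `Verified` dropdown. The helper names are assumptions; the RGB values are the Excel spec's `#FFF2CC` and `#EFEFEF`. API grid indexes are zero-based with an exclusive end, so sheet row 3 is index 2.

```python
FIRST_DATA_ROW = 2  # zero-based index of sheet row 3

# Excel spec fills: #FFF2CC (light yellow) and #EFEFEF (light gray).
YELLOW = {"red": 1.0, "green": 242 / 255, "blue": 204 / 255}
GRAY = {"red": 239 / 255, "green": 239 / 255, "blue": 239 / 255}
FILL = {"unclear": YELLOW, "needs_review": YELLOW, "not_present": GRAY}


def grid(sheet_id, row0, row1, col0, col1):
    """Hypothetical helper: a GridRange with exclusive end indexes."""
    return {"sheetId": sheet_id, "startRowIndex": row0, "endRowIndex": row1,
            "startColumnIndex": col0, "endColumnIndex": col1}


def header_merge(sheet_id, n_cols):
    """Hypothetical helper: merge row 1 across the grid for the header."""
    return {"mergeCells": {"range": grid(sheet_id, 0, 1, 0, n_cols),
                           "mergeType": "MERGE_ALL"}}


def cell_requests(sheet_id, row, col, state, quote):
    """Hypothetical helper: set the source-quote note and state fill on one cell."""
    cell, fields = {}, []
    if quote:
        cell["note"] = quote
        fields.append("note")
    if state in FILL:  # `answered` is absent from FILL, so it keeps the default
        cell["userEnteredFormat"] = {"backgroundColor": FILL[state]}
        fields.append("userEnteredFormat.backgroundColor")
    if not fields:
        return []
    return [{"repeatCell": {"range": grid(sheet_id, row, row + 1, col, col + 1),
                            "cell": cell, "fields": ",".join(fields)}}]


def verified_dropdown(sheet_id, col, n_docs):
    """Hypothetical helper: restrict a Verified column to the three marks."""
    rows = (FIRST_DATA_ROW, FIRST_DATA_ROW + n_docs)
    return {"setDataValidation": {
        "range": grid(sheet_id, *rows, col, col + 1),
        "rule": {
            "condition": {"type": "ONE_OF_LIST",
                          "values": [{"userEnteredValue": v} for v in "✓✗?"]},
            "showCustomUi": True,  # render as a dropdown
            "strict": True,        # reject anything else
        },
    }}
```

Collect the results into one list and send it with `sheets.spreadsheets().batchUpdate(spreadsheetId=..., body={"requests": requests}).execute()`. The `fields` mask names only what changes, so the cell's value is left untouched.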

**Sheet: `Flags`**
- Same as Excel spec. One row per flagged cell.

**Sheet: `_schema`**
- Column definitions from `.review-schema.yaml`.

**Sheet: `_summary`**
- Counts, flagged columns, verification reminder.

## Sheets-specific advantages to use

- **Hyperlinks to source documents.** If the reviewed documents are in Drive (common for VDR exports and internal repositories), each row's document name should be a hyperlink to the file. This is the click-to-source pattern, and Sheets does it natively.
- **Shared review.** Sheets handles concurrent review better than a local `.xlsx`. If the deal team wants to divide verification work, this is the format to use.
- **Named ranges for the schema.** Define a named range over each column so downstream analysis (pivot tables, conditional counts) stays readable.
- **Conditional formatting by state column.** If you write a hidden `_state` column per data column, you can drive the color coding from it with conditional formatting rules. This is cleaner than per-cell formatting and survives sorting.
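
One possible sketch of the hyperlink, named-range, and state-column requests. It attaches the link through `textFormat.link` rather than a `HYPERLINK()` formula, so the document name is written as a plain string and never parsed. The helper names and the `col_` prefix are assumptions; the RGB values are the Excel spec's `#FFF2CC` and `#EFEFEF`.

```python
import re

FIRST_DATA_ROW = 2  # zero-based index of sheet row 3

# Excel spec fills: #FFF2CC (light yellow) and #EFEFEF (light gray).
YELLOW = {"red": 1.0, "green": 242 / 255, "blue": 204 / 255}
GRAY = {"red": 239 / 255, "green": 239 / 255, "blue": 239 / 255}
FILL = {"unclear": YELLOW, "needs_review": YELLOW, "not_present": GRAY}


def col_letter(index):
    """Hypothetical helper: zero-based column index to A1 letters."""
    letters, index = "", index + 1
    while index:
        index, rem = divmod(index - 1, 26)
        letters = chr(ord("A") + rem) + letters
    return letters


def data_range(sheet_id, col, n_docs):
    """Hypothetical helper: the document rows of a single column."""
    return {"sheetId": sheet_id, "startRowIndex": FIRST_DATA_ROW,
            "endRowIndex": FIRST_DATA_ROW + n_docs,
            "startColumnIndex": col, "endColumnIndex": col + 1}


def linked_name(sheet_id, row, name, url):
    """Hypothetical helper: write the document name in column A as a link."""
    cell = {"userEnteredValue": {"stringValue": name},
            "userEnteredFormat": {"textFormat": {"link": {"uri": url}}}}
    return {"updateCells": {
        "start": {"sheetId": sheet_id, "rowIndex": row, "columnIndex": 0},
        "rows": [{"values": [cell]}],
        "fields": "userEnteredValue,userEnteredFormat.textFormat.link"}}


def named_column(sheet_id, col, n_docs, column_id):
    """Hypothetical helper: name a column; the prefix avoids A1-like names."""
    name = "col_" + re.sub(r"\W+", "_", column_id, flags=re.ASCII)
    return {"addNamedRange": {"namedRange": {
        "name": name, "range": data_range(sheet_id, col, n_docs)}}}


def state_coloring(sheet_id, data_col, state_col, n_docs):
    """Hypothetical helper: hide the _state column and color data_col from it."""
    # Column is absolute and row is relative, so each row reads its own state.
    ref = f"${col_letter(state_col)}{FIRST_DATA_ROW + 1}"
    requests = [{"updateDimensionProperties": {
        "range": {"sheetId": sheet_id, "dimension": "COLUMNS",
                  "startIndex": state_col, "endIndex": state_col + 1},
        "properties": {"hiddenByUser": True}, "fields": "hiddenByUser"}}]
    for state, color in FILL.items():  # one rule per colored state
        condition = {"type": "CUSTOM_FORMULA",
                     "values": [{"userEnteredValue": f'={ref}="{state}"'}]}
        requests.append({"addConditionalFormatRule": {"index": 0, "rule": {
            "ranges": [data_range(sheet_id, data_col, n_docs)],
            "booleanRule": {"condition": condition,
                            "format": {"backgroundColor": color}}}}})
    return requests
```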

## Sheets-specific gotchas

- **Notes are per-cell and invisible in print.** If the output will be printed or exported to PDF for a partner meeting, also write the quotes into the `Flags` sheet so they survive.
- **Sheets has a limit of 10 million cells per spreadsheet.** A typical legal review won't reach it, but if someone tries to grid 50,000 documents with 30 columns plus source columns, warn them.
- **Sharing defaults.** Per the plugin practice profile, this is attorney work product. Create the spreadsheet with restricted sharing (owner only), and tell the user to share it deliberately. Do not default to "anyone with the link."
- **Formula escaping.** If a verbatim quote begins with `=`, `+`, `-`, or `@`, prefix it with a single quote (`'`) so Sheets doesn't try to parse it as a formula. This is a real failure mode: a contract clause that starts "- The parties agree..." will render as a formula error without the escape.
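
The size and sharing gotchas can be turned into two quick checks, sketched here. The helper names are assumptions. The warning threshold is the case named above (50,000 documents with 30 columns plus source columns), and each schema column may carry up to four physical columns (value, source, `_state`, `Verified`).

```python
CELL_LIMIT = 10_000_000
WARN_CELLS = 50_000 * 30 * 2  # 50,000 documents, 30 columns plus source columns


def review_cells(n_docs, n_schema_cols, cols_per_field):
    """Hypothetical helper: cell count for the Review sheet alone."""
    rows = n_docs + 2                          # header row + label row
    cols = 1 + n_schema_cols * cols_per_field  # column A + schema columns
    return rows * cols


def should_warn(n_cells):
    """Hypothetical helper: True once the grid passes the warning threshold."""
    return n_cells > WARN_CELLS


def non_owner_permissions(permissions):
    """Hypothetical helper: Drive permission entries other than the owner's."""
    return [p for p in permissions if p.get("role") != "owner"]


print(review_cells(50_000, 30, 2))  # 3050122: value + source
print(review_cells(50_000, 30, 4))  # 6050242: plus _state and Verified
```

For the sharing check, pass in the list from the Drive v3 call `drive.permissions().list(fileId=..., fields="permissions(id,type,role)").execute()["permissions"]`, which needs a Drive scope. A non-empty result means the file is not owner-only.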

## What not to do

Same as the Excel spec: no confidence percentages, no truncated quotes, no merged cells in the data region, and always write the `_schema` and `_summary` sheets.


## Formula injection defense

Before writing any cell in Excel, Sheets, or CSV output, neutralize formula injection. Counterparty-sourced text (contract quotes, party names, registered agent data, CLM exports) is attacker-controlled. A cell starting with `=`, `+`, `-`, `@`, `\t` (tab), `\r` (carriage return), or `\n` (newline) will be interpreted as a formula or break the row structure.

- **Prefix with a single quote:** write `'=SUM(A1:A10)` so that `=SUM(A1:A10)` is displayed as text, not executed.
- **Applies to every cell that contains text sourced from a document, a tool result, or a user paste.** Column headers you control and computed values you produce are safe.
- **CSV: also escape embedded commas, double quotes, newlines** (RFC 4180 quoting).
- This is not optional. A spreadsheet that triggers a macro or exfiltrates data via DDE when your user opens it in Excel is a supply-chain attack on that user.
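
A minimal sketch of these rules, assuming untrusted values arrive as strings and values you compute arrive as numbers. The helper names are hypothetical. The standard `csv` module handles quoting of commas, double quotes, and newlines.

```python
import csv
import io

TRIGGERS = ("=", "+", "-", "@", "\t", "\r", "\n")


def neutralize(value):
    """Hypothetical helper: prefix risky strings with a single quote."""
    # Assumption: non-strings are values you computed, so they pass through.
    if isinstance(value, str) and value.startswith(TRIGGERS):
        return "'" + value
    return value


def to_csv(header, rows):
    """Hypothetical helper: CSV text with every data cell neutralized."""
    buffer = io.StringIO()
    writer = csv.writer(buffer)  # quotes commas, double quotes, and newlines
    writer.writerow(header)      # headers are yours, so they are written as-is
    for row in rows:
        writer.writerow([neutralize(cell) for cell in row])
    return buffer.getvalue()


print(neutralize("- The parties agree"))  # '- The parties agree
```

When writing through the Sheets values API, pair the prefix with `valueInputOption="USER_ENTERED"`, which parses input as if typed. `RAW` stores strings as-is, so the quote would likely stay visible, as it may when a CSV is opened in Excel.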

