# M&A Diligence — Standard Column Set

This is the default schema for a buy-side review of the target's contracts. Add or cut columns to fit the deal. It is a starting point, not a checklist: the purchase agreement's reps and the request list determine what actually matters.

```yaml
schema:
  name: "M&A Diligence — Standard"
  columns:
    - id: counterparty
      label: "Counterparty"
      type: verbatim
      prompt: "Name the contracting party other than the target entity, exactly as it appears."

    - id: agreement_type
      label: "Agreement Type"
      type: classify
      options: [msa, purchase_order, license_in, license_out, lease, services, supply, distribution, nda, joint_venture, loan, guaranty, employment, other]
      prompt: "What kind of agreement is this?"

    - id: effective_date
      label: "Effective Date"
      type: date
      prompt: "When did this agreement become effective?"

    - id: term
      label: "Term"
      type: duration
      prompt: "What is the initial term?"

    - id: auto_renewal
      label: "Auto-Renewal"
      type: classify
      options: [none, annual, fixed_period, evergreen]
      prompt: "Does the agreement auto-renew? On what cycle?"

    - id: termination_for_convenience
      label: "Termination for Convenience"
      type: classify
      options: [none, either_party, target_only, counterparty_only]
      prompt: "Can either party terminate without cause? Who?"

    - id: termination_notice
      label: "Termination Notice Period"
      type: duration
      prompt: "How much notice is required to terminate?"

    - id: change_of_control
      label: "Change of Control"
      type: classify
      options: [silent, consent_required, consent_not_unreasonably_withheld, automatic_termination, notice_only, counterparty_right_to_terminate]
      prompt: "Does the agreement address a change of control of the target? What triggers and what happens?"

    - id: assignment
      label: "Assignment"
      type: classify
      options: [silent, consent_required, consent_not_unreasonably_withheld, freely_assignable, assignable_to_affiliates, non_assignable]
      prompt: "Can the target assign this agreement? What restrictions apply?"

    - id: exclusivity
      label: "Exclusivity / Non-Compete"
      type: classify
      options: [none, exclusive_supplier, exclusive_customer, non_compete, non_solicit, territory_restriction, most_favored_nation]
      prompt: "Does the agreement restrict either party from competing or contracting with others?"

    - id: liability_cap
      label: "Liability Cap"
      type: currency
      prompt: "Is there a cap on liability? What is the amount or multiplier?"

    - id: indemnification
      label: "Indemnification"
      type: classify
      options: [none, mutual, target_indemnifies, counterparty_indemnifies, ip_only, third_party_claims_only]
      prompt: "Who indemnifies whom, and for what?"

    - id: governing_law
      label: "Governing Law"
      type: verbatim
      prompt: "What jurisdiction's law governs?"

    - id: dispute_resolution
      label: "Dispute Resolution"
      type: classify
      options: [litigation, arbitration_binding, arbitration_nonbinding, mediation_first, silent]
      prompt: "How are disputes resolved?"

    - id: most_favored_nation
      label: "MFN / Pricing Protection"
      type: classify
      options: [none, mfn_pricing, price_matching, benchmarking_right]
      prompt: "Is there a most-favored-nation or pricing protection clause?"

    - id: minimum_commitments
      label: "Minimum Purchase / Volume Commitments"
      type: currency
      prompt: "Are there minimum purchase, volume, or spend commitments?"

    - id: ip_ownership
      label: "IP Ownership"
      type: classify
      options: [each_owns_own, target_owns_work_product, counterparty_owns_work_product, joint, license_only, silent]
      prompt: "Who owns intellectual property created or used under the agreement?"

    - id: confidentiality_term
      label: "Confidentiality Survival"
      type: duration
      prompt: "How long do confidentiality obligations survive termination?"

    - id: insurance_requirements
      label: "Insurance Requirements"
      type: classify
      options: [none, general_liability, professional_liability, cyber, workers_comp, umbrella]
      prompt: "What insurance must be maintained?"

    - id: audit_rights
      label: "Audit Rights"
      type: classify
      options: [none, counterparty_may_audit_target, target_may_audit_counterparty, mutual]
      prompt: "Does either party have audit rights?"

    - id: notices
      label: "Notice Requirements"
      type: verbatim
      prompt: "What is the notice address and method for the target?"
```
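
Each column's `type` shapes what a valid answer looks like. The sketch below shows sample answers for a few columns of one contract, listed by column `id`. Every value is a hypothetical placeholder, not real contract data.

```yaml
# Sample answers: all values are illustrative.
counterparty: "Example Supplier LLC"   # verbatim: copied exactly as it appears
agreement_type: supply                 # classify: one of the column's options
effective_date: "2023-01-15"           # date: ISO date, quoted to stay a string
term: "3 years"                        # duration: number plus unit
change_of_control: consent_required    # classify: one of the column's options
liability_cap: "1,000,000 USD"         # currency: number plus currency code
```

Holding `classify` answers to the listed options is what lets the deal team sort and filter a column across many contracts.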

## Common additions by deal type

- **Tech / IP-heavy targets:** source code escrow, open-source restrictions, data rights, model training rights, API access
- **Healthcare / life sciences:** BAA presence, regulatory filing obligations, FDA correspondence, clinical trial obligations
- **Government contractors:** novation consent requirements, flow-down clauses, security clearance, FAR/DFARS citations
- **Real estate:** renewal options, rent escalation, CAM provisions, subordination, estoppel requirements
- **Regulated financial services:** regulatory approval conditions, capital requirements, FINRA/SEC filing triggers
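
Each item in these lists can become a column with the same fields the standard schema uses. A minimal sketch for three of them follows; the `id`, `label`, `options`, and `prompt` values are assumptions chosen for illustration and should be adjusted to the deal.

```yaml
    # Hypothetical columns: ids, labels, options, and prompts are illustrative assumptions.
    # Indented to sit under schema.columns alongside the standard columns.

    # Tech / IP-heavy targets
    - id: source_code_escrow
      label: "Source Code Escrow"
      type: classify
      options: [none, target_deposits, counterparty_deposits]
      prompt: "Does the agreement require source code escrow? Who deposits?"

    # Healthcare / life sciences
    - id: baa_presence
      label: "BAA Presence"
      type: classify
      options: [none, attached, referenced_not_attached]
      prompt: "Is a BAA attached to or referenced in the agreement?"

    # Government contractors
    - id: far_dfars_citations
      label: "FAR/DFARS Citations"
      type: verbatim
      prompt: "List the FAR or DFARS clauses the agreement cites, exactly as they appear."
```

`classify` fits when the likely answers are known in advance; `verbatim` fits when the exact wording matters, as with clause citations.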

## Common cuts for a fast first pass

For a time-pressured initial screen, these 6 columns answer 80% of the early deal questions: counterparty, effective_date, term, change_of_control, assignment, termination_for_convenience. Run those first, expand the schema once the deal team has prioritized.
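
One way to express that cut is a trimmed schema, sketched below. The column ids, labels, types, and options match the standard set; the schema `name` is a hypothetical label.

```yaml
schema:
  name: "M&A Diligence: Fast First Pass"  # hypothetical name
  columns:
    # Who the contract is with and how long it runs
    - id: counterparty
      label: "Counterparty"
      type: verbatim
      prompt: "Name the contracting party other than the target entity, exactly as it appears."

    - id: effective_date
      label: "Effective Date"
      type: date
      prompt: "When did this agreement become effective?"

    - id: term
      label: "Term"
      type: duration
      prompt: "What is the initial term?"

    # Whether the deal itself could disturb the contract
    - id: change_of_control
      label: "Change of Control"
      type: classify
      options: [silent, consent_required, consent_not_unreasonably_withheld, automatic_termination, notice_only, counterparty_right_to_terminate]
      prompt: "Does the agreement address a change of control of the target? What triggers and what happens?"

    - id: assignment
      label: "Assignment"
      type: classify
      options: [silent, consent_required, consent_not_unreasonably_withheld, freely_assignable, assignable_to_affiliates, non_assignable]
      prompt: "Can the target assign this agreement? What restrictions apply?"

    # Whether either side can exit without cause
    - id: termination_for_convenience
      label: "Termination for Convenience"
      type: classify
      options: [none, either_party, target_only, counterparty_only]
      prompt: "Can either party terminate without cause? Who?"
```

Keeping the ids and options identical to the standard set should let first-pass answers line up with the full schema when it is expanded later.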
