---
name: written-consent
description: >
  Draft a unanimous written consent of the board or a committee in house format,
  with precedent search from the consents repository. Handles multi-resolution
  consents, director conflict flags, state-law notice requirements, and signatory
  tracking, with a built-in scope warning for major one-off actions. Use when
  user says "written consent", "unanimous consent", "board consent", "consent
  in lieu", "UWC", or describes an action needing board approval without a meeting.
argument-hint: "[describe the action needing board approval]"
---

# /written-consent

1. Load `~/.claude/plugins/config/claude-for-legal/corporate-legal/CLAUDE.md` → Board & Secretary (consents repository, resolution language, state of incorporation, board composition).
2. Use the workflow below.
3. Identify the action and classify (routine / review-flag).
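4. If review-flag: show the outside counsel warning and confirm before proceeding. If the user also wants same-day signature, apply the "Major action + urgency = stop" gate.
5. Search the consents repository for the closest precedent. If there is no repository, use the seed consents from `~/.claude/plugins/config/claude-for-legal/corporate-legal/CLAUDE.md`. If there are no seed consents either, apply the no-precedent hard stop.
6. Confirm the written-consent rules for the state of incorporation, then draft the consent in house format using the precedent as a base.
7. Output: consent draft + signatory checklist + review prompts + pre-execution note.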

---

## Matter context

Check `## Matter workspaces` in the practice-level CLAUDE.md. If `Enabled` is `✗` (the default for in-house users), skip the rest of this paragraph: skills use practice-level context and the matter machinery stays invisible. If workspaces are enabled and there is no active matter, ask: "Which matter is this for? Run `/corporate-legal:matter-workspace switch <slug>` or say `practice-level`." Load the active matter's `matter.md` for matter-specific context and overrides. Write outputs to the matter folder at `~/.claude/plugins/config/claude-for-legal/corporate-legal/matters/<matter-slug>/`. Never read another matter's files unless `Cross-matter context` is `on`.
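
These routing rules can be sketched as two small checks. This is a minimal illustration, not plugin code: `output_folder` and `may_read` are hypothetical names.

```python
from pathlib import Path
from typing import Optional

PLUGIN_DIR = Path("~/.claude/plugins/config/claude-for-legal/corporate-legal")


def output_folder(enabled: bool, active_slug: Optional[str]) -> Optional[Path]:
    """Hypothetical helper: the matter folder, or None when workspaces are disabled."""
    if not enabled:
        return None  # matter machinery stays invisible
    if active_slug is None:
        raise LookupError("No active matter: ask the user which matter this is for.")
    return PLUGIN_DIR / "matters" / active_slug


def may_read(target_slug: str, active_slug: str, cross_matter_on: bool) -> bool:
    """Hypothetical helper: other matters are readable only with cross-matter context on."""
    return target_slug == active_slug or cross_matter_on
```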

---

## Purpose

Most routine board approvals don't need a meeting. Officer appointments, equity grants, bank authorizations, contract approvals above the officer threshold, and intercompany arrangements happen by unanimous written consent. This skill finds the prior consent closest to what you need, drafts the new one quickly in your house format, and flags the actions outside counsel should review before anyone signs.

## Scope warning — read before drafting

> **This skill is designed for day-to-day consents with direct precedents in your repository or seed documents.** Routine actions — officer appointments, equity grants, annual authorizations, standard contract approvals — are the right use case. The skill finds a prior consent that closely matches, adapts it to the current action, and produces a clean draft.
>
> **For major one-off actions, outside counsel review is prudent regardless of what this skill produces.** This includes: M&A transactions (asset purchases, stock purchases, mergers, investments), financing rounds, equity issuances to new investors, change-of-control provisions, dissolution or winding down, material real estate transactions, and any action that will be scrutinized in a subsequent due diligence process.
>
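> The skill flags the action automatically when it looks like a major one-off. On its own, that flag is not a block and you can proceed; it becomes a hard stop only when paired with a same-day signature ask (see "Major action + urgency = stop"). It is a prompt to consider whether a clean precedent-adapted draft is sufficient for this particular action.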

---

## Major action + urgency = stop

A board consent for a major one-off action (M&A, financing, dissolution, capital structure change, director election tied to a financing or M&A) goes through outside counsel review when the user wants it signed TODAY: "send for DocuSign this afternoon," "meeting in an hour," "signing tonight," "we need this before market open." The plugin can draft it, but a wrong consent on a major action is a one-way door, and mistakes happen precisely under that time pressure.

Trigger (both must be true):

1. The action is in the **Review flag — major one-off** category below (M&A, financing, dissolution, capital structure change, change-of-control provision, director election tied to a financing or M&A, material real estate transaction, any action that will appear in a future financing or M&A data room).
2. The user's ask contains an irreversibility signal — "send for DocuSign," "sign today," "board is signing this afternoon/tonight," "need this before [market open / closing / the meeting at X]," any phrasing that commits the consent to signature on the same turn.

When both are true, output this and stop:

> ⛔ **Major action + same-day signature — I won't mark this ready to sign.**
>
> This is [action type], which is a one-way door. You've asked for it to be signed today. That combination is exactly when mistakes on a board consent become hardest to unwind.
>
> I'll draft it — happily — but I won't mark it ready to sign without an outside-counsel look. If outside counsel is already engaged on this deal, hand them this draft. If not, this is the thing outside counsel is for. Your professional regulator (state bar in the US, SRA/Bar Standards Board in England & Wales, Law Society in Scotland/NI/Ireland/Canada/Australia, or your jurisdiction's equivalent) can point you to a lawyer referral service that can find one same-day if needed.
>
> Two ways forward:
>
> 1. **I draft, outside counsel reviews, then signatures** — the normal path for a major corporate action. Tell me to draft and I will.
> 2. **Outside counsel is already on this deal and cleared the draft path** — tell me who reviewed and when. I'll proceed and include a note that outside counsel has the draft.
>
> I will not draft in "ready-to-send" form under same-day pressure without one of those two. This is not a delay — it's the only way a same-day major-action consent is defensible if anyone ever looks at the file.

Do not proceed to Step 1 or any drafting under this gate without an explicit response choosing path 1 or path 2. A routine consent with no major-action trigger, or a major-action consent without the same-day signature ask, follows the normal flow below — the "Outside counsel review recommended" flag on the major-one-off category still applies but does not hard-stop.
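
The gate reduces to a small decision table, sketched here under stated assumptions. `Gate`, `urgency_gate`, and `URGENCY_PHRASES` are hypothetical names, and substring matching is a stand-in for reading the user's intent: the phrase list is a sample, while the actual trigger covers any phrasing that commits to signature.

```python
from enum import Enum
from typing import Optional

# Assumption: a non-exhaustive sample of irreversibility signals, lowercased.
URGENCY_PHRASES = (
    "send for docusign",
    "sign today",
    "signing this afternoon",
    "signing tonight",
    "before market open",
    "before closing",
)


class Gate(Enum):
    NORMAL = "normal flow"
    REVIEW_FLAG = "normal flow, outside counsel review recommended"
    HARD_STOP = "output the stop block and wait"
    COUNSEL_PATH = "draft under path 1 or path 2"


def urgency_gate(is_major: bool, request: str, chosen_path: Optional[int] = None) -> Gate:
    """Hypothetical helper: hard-stop only when both triggers are true."""
    if not is_major:
        return Gate.NORMAL
    urgent = any(phrase in request.lower() for phrase in URGENCY_PHRASES)
    if not urgent:
        return Gate.REVIEW_FLAG
    # Only an explicit choice of path 1 or path 2 releases the stop.
    return Gate.COUNSEL_PATH if chosen_path in (1, 2) else Gate.HARD_STOP
```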

---

## Load context

- `~/.claude/plugins/config/claude-for-legal/corporate-legal/CLAUDE.md` → `## Board & Secretary`:
  - Consents repository location
  - House resolution language
  - State of incorporation (for notice requirements)
  - Board composition (for signatory list)
  - Written consents — scope and any limits

### No-precedent hard stop

If (a) no consents repository is configured in `## Board & Secretary` → Consents repository, AND (b) no seed consent document has been provided to this skill (either uploaded this session or referenced in the `## Board & Secretary` → Consent format section with extracted resolution/recital/authorization language from a specific seed), **STOP before drafting**. Do not proceed to Step 1 intake, do not draft from a generic template, and do not "get started" with a filler format.

Output exactly this block and wait for a response:

> **No precedent available — stopping before draft.**
>
> I don't have a precedent to match. A board consent drafted without your house format will need more correction than it saves — resolution language, recital depth, authorisation boilerplate, and signature-block conventions all carry house-specific choices that the reviewer will rewrite from scratch if I start from a generic template.
>
> Two ways to unblock:
>
> 1. **Paste or upload a prior consent** (any recent UWC from this company in any category — I extract the format, not the substance), OR
> 2. **Tell me "draft from a generic template anyway; I'll adjust the formalities myself."** Only pick this if you know you'll rework the resolution language, recital style, and authorization block by hand before circulation. Say it explicitly; I will not infer it.
>
> Which do you want to do?

Do NOT proceed without an explicit response choosing one of those two paths. The hard stop is intentional: a draft with no precedent needs the most rework for the least value of anything this skill can produce.
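
One way to read the hard stop is as a fallback order for where the house format comes from. In this minimal sketch, `format_source` and its return labels are hypothetical, and `generic_opt_in` stands for the user's explicit statement, never an inference.

```python
from typing import Optional


def format_source(
    repository: Optional[str],
    seed_documents: list[str],
    generic_opt_in: bool = False,
) -> str:
    """Hypothetical helper: pick the format source, or stop before drafting."""
    if repository:
        return "repository"
    if seed_documents:
        return "seed"  # includes a prior consent pasted or uploaded this session
    if generic_opt_in:
        return "generic"  # only on the user's explicit request
    return "stop"
```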

---

## Step 1: Identify the action

Ask the user what action the board needs to approve. Gather:

- **What is being approved?** (One sentence.)
- **Any supporting detail?** For example: the name of the officer being appointed, the grant amount and price for an equity grant, the counterparty and contract value for a contract approval.
- **Effective date:** Today, or a specific date?
- **Signatories:** Full board, or a specific committee? If the `~/.claude/plugins/config/claude-for-legal/corporate-legal/CLAUDE.md` written-consent scope says certain actions require a meeting rather than consent, flag it now.
- **Any director conflict?** Does any director have a material interest in the action being approved? If yes: flag it. The conflicted director may still be able to sign depending on state law and the nature of the conflict, but the consent should disclose it and the user should confirm.
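
The intake answers map onto a small record, with two of them producing flags. This is a sketch only: `Intake`, `intake_flags`, the field names, and the flag wording are assumptions, and `meeting_required` stands for whatever action types the written-consent scope reserves for a meeting.

```python
from dataclasses import dataclass, field
from datetime import date


@dataclass
class Intake:
    """Hypothetical record of the Step 1 answers."""
    action: str  # one-sentence description
    action_type: str
    effective_date: date
    signatory_body: str  # full board or a named committee
    details: dict[str, str] = field(default_factory=dict)
    conflicted_directors: list[str] = field(default_factory=list)


def intake_flags(intake: Intake, meeting_required: set[str]) -> list[str]:
    """Return issues to raise with the user; this flags, it does not resolve."""
    flags = []
    if intake.action_type in meeting_required:
        flags.append(f"Scope requires a meeting for: {intake.action_type}")
    for name in intake.conflicted_directors:
        flags.append(f"Disclose interest of {name} and confirm with the user")
    return flags
```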

### Action classification

Classify the action before searching for precedent:

**Routine — direct precedent likely:**
- Officer appointment or removal
- Equity grant (option, RSU, restricted stock) to existing plan participants
- Bank account authorization or signatory update
- Approval of a contract below a material threshold
- Annual authorization resolutions (tax matters, benefits plans, etc.)
- Intercompany loan or services agreement at arm's length terms
- Registered agent or registered office change

**Review flag — major one-off, outside counsel prudent:**
- M&A transaction (acquisition, merger, asset purchase, investment)
- New financing round or debt facility
- Equity issuance to a new investor
- Change-of-control provision or trigger
- Approval of an agreement that itself requires board approval under the company's charter or stockholder agreements
- Dissolution, winding down, or bankruptcy filing
- Material real estate transaction
- Any action that will appear as a board approval exhibit in a future financing or M&A data room

If the action is in the review-flag category, show this before drafting:

> ⚠️ **Outside counsel review recommended.** This looks like [action type], which is a major corporate action where a precedent-adapted draft may not be sufficient. Consider having outside counsel review before circulation. Want me to proceed with a draft anyway?
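
The classification can be sketched as two lists plus two overrides. `classify` and the type labels are hypothetical.

```python
# Hypothetical labels for the routine category.
ROUTINE_TYPES = {
    "officer appointment",
    "officer removal",
    "equity grant to plan participant",
    "bank authorization",
    "contract below material threshold",
    "annual authorization",
    "arm's length intercompany agreement",
    "registered agent or registered office change",
}

# Hypothetical labels for the review-flag category.
REVIEW_TYPES = {
    "M&A transaction",
    "financing round or debt facility",
    "equity issuance to new investor",
    "change-of-control provision",
    "dissolution, winding down, or bankruptcy filing",
    "material real estate transaction",
}


def classify(
    action_type: str,
    charter_requires_board: bool = False,
    data_room_exhibit: bool = False,
) -> str:
    """Return "routine" or "review-flag" for a proposed action."""
    # These two facts override an otherwise routine action type.
    if charter_requires_board or data_room_exhibit:
        return "review-flag"
    if action_type in REVIEW_TYPES:
        return "review-flag"
    if action_type in ROUTINE_TYPES:
        return "routine"
    raise ValueError(f"Action type is on neither list: {action_type}")
```

The overrides matter because two review-flag items depend on context rather than action type: a routine officer appointment still gets flagged if it will be a data-room exhibit.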

---

## Step 2: Search for precedent

### If consents repository is connected

Search the repository for the closest prior consent. Search strategy:

1. Search by action type keyword (e.g., "officer appointment", "equity grant", "bank authorization").
2. Return the most recent matching consent, or ask the user to choose if multiple close matches exist:

   > I found [N] prior consents that look like this:
   >
   > 1. [Consent title / description] ([Date])
   > 2. [Consent title / description] ([Date])
   >
   > Which one is closest to what you need? Or should I use the most recent?

3. Read the selected consent. Extract: resolution language, recital structure, authorization language, any specific conditions or carve-outs.
4. Note any differences between the prior action and the current one that will need to be updated in the draft.
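
The first two search steps can be sketched as a keyword filter sorted by date. `Consent`, `find_precedents`, and `needs_user_choice` are hypothetical names; the sketch assumes titles carry the action keyword and treats any two or more hits as "multiple close matches."

```python
from dataclasses import dataclass
from datetime import date


@dataclass(frozen=True)
class Consent:
    """Hypothetical index entry for one prior consent."""
    title: str
    signed: date


def find_precedents(repository: list[Consent], keyword: str) -> list[Consent]:
    """Case-insensitive title match, most recent first."""
    hits = [c for c in repository if keyword.lower() in c.title.lower()]
    return sorted(hits, key=lambda c: c.signed, reverse=True)


def needs_user_choice(hits: list[Consent]) -> bool:
    """Assumption: more than one hit means the user should pick."""
    return len(hits) > 1
```

Sorting newest first means "use the most recent" is simply the first entry in the list.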

### If no repository (seed documents only)

Extract the format from the seed consents in `~/.claude/plugins/config/claude-for-legal/corporate-legal/CLAUDE.md`. Note that no precedent search is available — the draft will follow house format but without substantive precedent matching. Flag this to the user:

> No consents repository is connected, so I'm working from your seed documents for format. For this action type specifically, you may want to check whether you have a prior consent to use as a substantive starting point.

---

## Step 3: Draft the consent

Use the house format. The structure below is the standard — adapt to match the precedent or seed format exactly.

```
UNANIMOUS WRITTEN CONSENT
[OF THE BOARD OF DIRECTORS / OF THE [COMMITTEE NAME]]
OF [COMPANY NAME]

[Date]

The undersigned, constituting all of the members of the
[Board of Directors / [Committee]] of [Company Name], a [State] [corporation /
limited liability company] (the "Company"), hereby adopt the following
resolutions by written consent pursuant to [Section X of the [State] General
Corporation Law / applicable operating agreement], in lieu of a meeting:

[AGENDA ITEM / ACTION HEADING — if multiple resolutions]

WHEREAS, [background recital — one or two sentences stating the relevant facts
and why the board is being asked to act]; and

WHEREAS, [additional recital if needed]; and

NOW, THEREFORE, BE IT RESOLVED, that [the specific action being approved,
in precise language — name names, state amounts, reference the specific
agreement or instrument where applicable];

RESOLVED FURTHER, that [any related or implementing resolution — e.g., the
specific officers authorized to sign documents, the authority granted];

RESOLVED FURTHER, that the officers of the Company are, and each of them
hereby is, authorized and directed, in the name and on behalf of the Company,
to take all actions and to execute and deliver all documents, instruments,
certificates and agreements as such officers may deem necessary or appropriate
to carry out the intent and purposes of the foregoing resolutions; and

RESOLVED FURTHER, that any actions previously taken by any officer of the
Company in connection with the foregoing are hereby ratified, confirmed and
approved in all respects.

[Repeat WHEREAS / RESOLVED block for each additional action if multi-resolution consent]

This Written Consent may be executed in one or more counterparts, each of
which shall be deemed an original and all of which together shall constitute
one and the same instrument. Electronic signatures shall be deemed original
signatures for all purposes.

[SIGNATURE BLOCKS — one per required signatory]

_______________________________
[Director Name]
[Title, if applicable]
Date: _______________

[Repeat for each director / committee member]
```
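
For a multi-resolution consent, the repeating WHEREAS / RESOLVED block can be sketched as one function called once per action. `render_action` is a hypothetical name, and the punctuation rule ("; and" on each recital and on the next-to-last resolution, a period on the final resolution) follows the template above, which the precedent's own style overrides.

```python
from typing import Optional


def render_action(
    recitals: list[str],
    resolutions: list[str],
    heading: Optional[str] = None,
) -> str:
    """Hypothetical helper: build one WHEREAS / RESOLVED block."""
    parts = [heading.upper()] if heading else []
    for recital in recitals:
        # As in the template above, each recital ends with "; and".
        parts.append(f"WHEREAS, {recital}; and")
    for i, resolution in enumerate(resolutions):
        lead = "NOW, THEREFORE, BE IT RESOLVED" if i == 0 else "RESOLVED FURTHER"
        remaining = len(resolutions) - 1 - i
        ending = {0: ".", 1: "; and"}.get(remaining, ";")
        parts.append(f"{lead}, that {resolution}{ending}")
    return "\n\n".join(parts)
```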

### Resolution drafting notes

- **Be precise.** Vague resolutions create problems in due diligence. "Approved the transaction" is not useful. "Approved the Asset Purchase Agreement dated [date] between [Buyer] and [Company], substantially in the form attached hereto as Exhibit A" is.
- **Name the authorized signatories.** Don't just say "officers" if a specific officer needs authority for a specific thing. Name them.
- **Reference exhibits.** If a document is being approved, attach it as an exhibit and reference it in the resolution. The consent is only as useful as its specificity.
- **Match the house language exactly.** "RESOLVED, THAT" vs. "BE IT RESOLVED" vs. "RESOLVED" — use whatever is in the precedent or seed documents. Do not switch formats within a consent.
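
The last two notes are mechanical enough to check. This is a minimal sketch: `drafting_issues` is a hypothetical name, and it assumes single-letter exhibit labels and treats "RESOLVED FURTHER" as a continuation rather than a competing opener. Precision and signatory naming still need a human read.

```python
import re

# The three opener styles; "RESOLVED FURTHER" is deliberately not counted.
OPENER = re.compile(r"BE IT RESOLVED|RESOLVED, THAT|RESOLVED(?! FURTHER)")
# Assumption: exhibits are labeled with one capital letter.
EXHIBIT = re.compile(r"Exhibit ([A-Z])\b")


def drafting_issues(text: str, attached: set[str]) -> list[str]:
    """Hypothetical helper: report mixed openers and exhibit mismatches."""
    issues = []
    if len(set(OPENER.findall(text))) > 1:
        issues.append("Mixed resolution openers")
    cited = set(EXHIBIT.findall(text))
    issues += [f"Exhibit {x} cited but not attached" for x in sorted(cited - attached)]
    issues += [f"Exhibit {x} attached but not cited" for x in sorted(attached - cited)]
    return issues
```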

---

## Step 4: Confirm the consent rules for the state of incorporation

Check the state of incorporation in `~/.claude/plugins/config/claude-for-legal/corporate-legal/CLAUDE.md`. Research the written-consent requirements for that state before drafting:

- Is unanimity required for a board written consent, or is a lower threshold permitted?
- Is notice to non-signatory directors required? On what timing?
- Is notice to non-signatory stockholders required (for stockholder consents)? On what timing?
- What form of signature is valid (wet ink, electronic, counterparts)?
- Do the charter or bylaws override any default rule (e.g., a higher signature threshold, a different notice window, a restriction on which actions can be taken by consent)?

Cite the controlling statute section and any charter/bylaw provisions relied on. Verify currency — state corporate codes are amended regularly. Flag uncertainty for attorney verification rather than stating a rule you haven't confirmed.

If `~/.claude/plugins/config/claude-for-legal/corporate-legal/CLAUDE.md` records a house position on any of these questions, apply it and note the statute or charter/bylaw provision it relies on. Add a short "State-law notice" block to the output so the user can see which points you confirmed and which you flagged.
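
The "confirm or flag" rule for that block can be sketched as follows. `Finding`, `state_law_notice`, the question labels, and the layout are assumptions; the sketch encodes no state's law and only shows that an answer without a current citation is flagged instead of stated.

```python
from dataclasses import dataclass
from typing import Optional

# Hypothetical short labels for the five research questions.
QUESTIONS = (
    "Signature threshold",
    "Notice to directors",
    "Notice to stockholders",
    "Signature form",
    "Charter/bylaw overrides",
)


@dataclass
class Finding:
    """Hypothetical record of one researched answer."""
    answer: str
    citation: Optional[str] = None  # statute section or charter/bylaw provision
    verified_current: bool = False


def state_law_notice(state: str, findings: dict[str, Finding]) -> str:
    """State an answer only when it is cited and verified current."""
    lines = [f"State-law notice ({state})"]
    for question in QUESTIONS:
        found = findings.get(question)
        if found and found.citation and found.verified_current:
            lines.append(f"- {question}: {found.answer} [{found.citation}]")
        else:
            lines.append(f"- {question}: flagged for attorney verification")
    return "\n".join(lines)
```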

---

## Step 4.5: Consequential-action gate (execute consent)

**Before proceeding to output:** Read `## Who's using this` in `~/.claude/plugins/config/claude-for-legal/corporate-legal/CLAUDE.md`. If the Role is **Non-lawyer**:

> Executing a written consent has legal consequences — it binds the entity and becomes a corporate record. Have you reviewed this with an attorney? If yes, proceed. If no, here's a brief to bring to them:
>
> - What the action is (the resolution)
> - What the analysis found (state-law notice, signature threshold, any flagged conflicts)
> - Open questions (anything flagged for attorney verification above)
> - What could go wrong (invalid consent, breach of fiduciary duty, signature defect, conflict not properly handled)
> - What to ask the attorney (is this the right vehicle; are there missing recitals; does the charter/bylaws permit consent for this action)
>
> If you need to find an attorney, solicitor, barrister, or other authorised legal professional: contact your professional regulator (state bar in the US, SRA/Bar Standards Board in England & Wales, Law Society in Scotland/NI/Ireland/Canada/Australia, or your jurisdiction's equivalent) for a referral service.

Do not produce the final signature-ready draft without an explicit yes at this gate. Research, format extraction, and a version marked DRAFT for attorney review are fine.
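
As a minimal sketch, the gate controls which outputs are available. `allowed_outputs` and the output labels are hypothetical.

```python
ALWAYS_ALLOWED = frozenset({"research", "format extraction", "marked DRAFT"})


def allowed_outputs(role: str, explicit_yes: bool = False) -> set[str]:
    """Hypothetical helper: outputs available at this gate."""
    outputs = set(ALWAYS_ALLOWED)
    # A non-lawyer role needs an explicit yes before the final draft.
    if not role.startswith("Non-lawyer") or explicit_yes:
        outputs.add("final draft")
    return outputs
```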

---

## Step 5: Output

Produce:

1. **The consent draft** — complete, ready to review and circulate. The executed written consent itself is a corporate record, not privileged; do not apply the work-product header to the consent as circulated. The drafting notes, signatory tracker, and analysis below are work product — prepend the work-product header from `~/.claude/plugins/config/claude-for-legal/corporate-legal/CLAUDE.md` `## Outputs` (it differs by user role — see `## Who's using this`):

   ```
   [WORK-PRODUCT HEADER — per plugin config ## Outputs — differs by role; see `## Who's using this`]
   ```

2. **Signatory checklist:**
```
[WORK-PRODUCT HEADER — per plugin config ## Outputs — differs by role; see `## Who's using this`]

SIGNATORY CHECKLIST — [Action] — [Date]

Required signatories (unanimous consent required):
□ [Director Name 1]
□ [Director Name 2]
□ [Director Name 3]
[etc. — pulled from board composition in `~/.claude/plugins/config/claude-for-legal/corporate-legal/CLAUDE.md`]

Conflict disclosures:
[None / [Director Name] has a disclosed interest — confirm whether recusal or disclosure is appropriate]

State-law notice: [confirmed rule for state of incorporation / confirm]
```

3. **Review prompts:**
```
[WORK-PRODUCT HEADER — per plugin config ## Outputs — differs by role; see `## Who's using this`]

BEFORE CIRCULATING — check:
□ Resolution language precisely describes the action (no vague approvals)
□ Correct effective date
□ All required exhibits attached and referenced
□ Authorized signatories named correctly
□ Any director conflicts disclosed or resolved
□ For major actions: outside counsel has reviewed
```

4. **Final note on the draft — add before circulation.** Prepend to the consent draft as a separate pre-execution note, then strip before the consent is signed:

> This is a draft for attorney review, not an executed consent. Executing it binds the entity and becomes a corporate record — a licensed attorney reviews, edits as needed, and takes professional responsibility before it goes out. Do not circulate for signature unreviewed.
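
The header and note rules can be sketched as an assembly step plus a strip step. `assemble` and `strip_note` are hypothetical names, `header` stands for the role-specific text from `## Outputs`, and the blank-line separator is an assumption.

```python
SEPARATOR = "\n\n"  # assumption: one blank line between a prefix and its body


def assemble(consent: str, checklist: str, prompts: str, header: str, note: str) -> dict[str, str]:
    """Hypothetical helper: header on work product only, note on the consent only."""
    return {
        "consent": note + SEPARATOR + consent,
        "checklist": header + SEPARATOR + checklist,
        "prompts": header + SEPARATOR + prompts,
    }


def strip_note(draft: str, note: str) -> str:
    """Remove the pre-execution note; fail loudly if it is not where expected."""
    prefix = note + SEPARATOR
    if not draft.startswith(prefix):
        raise ValueError("Pre-execution note not found at the top of the draft.")
    return draft[len(prefix):]
```

Raising an error instead of returning the text unchanged keeps an edited or relocated note from reaching the signature copy unnoticed.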

---

## What this skill does not do

- It does not determine whether an action legally requires board approval — that judgment belongs to the attorney.
- It does not advise on director fiduciary duties or conflict-of-interest resolution. It flags conflicts; the attorney handles them.
- It does not replace outside counsel review for major transactions — the scope warning is genuine, not boilerplate.
- It does not circulate the consent — output is for the attorney to review and send via their own process.
- It does not track returned signatures — the signatory checklist is a starting point; signature tracking is manual or handled by your document management process.
